# Key Changes
Source: https://modelcontextprotocol.io/specification/2026-07-28/changelog

This document lists changes made to the Model Context Protocol (MCP) specification since
the previous revision, [2025-11-25](/specification/2025-11-25).

## Major changes

1. Remove protocol-level sessions and the `Mcp-Session-Id` header from the Streamable HTTP transport. List endpoints (`tools/list`, `resources/list`, `prompts/list`) no longer vary per connection. Servers that need cross-call state use explicit, server-minted handles passed as ordinary tool arguments ([SEP-2567](https://github.com/modelcontextprotocol/modelcontextprotocol/pull/2567)).

2. Make MCP stateless: remove the `initialize`/`notifications/initialized` handshake. Every request now carries its protocol version and client capabilities in `_meta` (`io.modelcontextprotocol/protocolVersion`, `io.modelcontextprotocol/clientCapabilities`). Clients **SHOULD** identify themselves on each request (`io.modelcontextprotocol/clientInfo`), and servers **SHOULD** identify themselves in each result's `_meta` (`io.modelcontextprotocol/serverInfo`). Version mismatches return `UnsupportedProtocolVersionError` ([SEP-2575](https://github.com/modelcontextprotocol/modelcontextprotocol/pull/2575)).

3. Add `server/discover`: servers **MUST** implement this RPC to advertise their supported protocol versions, capabilities, and identity. Clients **MAY** call it before any other request for up-front version selection, or use it as a backward-compatibility probe on stdio ([SEP-2575](https://github.com/modelcontextprotocol/modelcontextprotocol/pull/2575)).

4. Replace the HTTP GET endpoint and `resources/subscribe`/`resources/unsubscribe` with `subscriptions/listen`: a single long-lived POST-response stream for opted-in server-to-client change notifications. Clients opt in to specific types (`toolsListChanged`, `promptsListChanged`, `resourcesListChanged`, `resourceSubscriptions`); the server acknowledges and tags notifications with `io.modelcontextprotocol/subscriptionId`. Request-scoped notifications such as `notifications/progress` and `notifications/message` continue to flow on the response stream of the request they relate to, not the `subscriptions/listen` stream ([SEP-2575](https://github.com/modelcontextprotocol/modelcontextprotocol/pull/2575)).

5. Remove `ping`, `logging/setLevel`, and `notifications/roots/list_changed`. The log level is now set per request via `io.modelcontextprotocol/logLevel` in `_meta`; servers **MUST NOT** emit `notifications/message` for requests that did not include this field ([SEP-2575](https://github.com/modelcontextprotocol/modelcontextprotocol/pull/2575)).

6. Move experimental tasks out of the core protocol and into an official extension (`io.modelcontextprotocol/tasks`). The redesigned extension replaces the blocking `tasks/result` method with polling via `tasks/get` and a new `tasks/update` for client-to-server input, removes `tasks/list`, and lets servers decide when to return a task handle to a client that declares the extension in the request's capabilities ([SEP-2663](https://github.com/modelcontextprotocol/modelcontextprotocol/pull/2663)).

7. Introduce the Multi Round-Trip Requests (MRTR) pattern, which replaces server-initiated requests such as `roots/list`, `sampling/createMessage`, and `elicitation/create`. Servers return an `InputRequiredResult` (`resultType: "input_required"`) whose `inputRequests` field carries the requests for the additional information needed to process the original request. Clients then retry the original request, supplying that information in `inputResponses` ([SEP-2322](https://github.com/modelcontextprotocol/modelcontextprotocol/pull/2322)).

8. All results now carry a required `resultType` field: `"complete"` for ordinary results and `"input_required"` for [multi round-trip request](/specification/2026-07-28/basic/patterns/mrtr) interim results. Clients **MUST** treat results from earlier-protocol servers that omit the field as `"complete"` ([SEP-2322](https://github.com/modelcontextprotocol/modelcontextprotocol/pull/2322)).

9. Remove SSE stream resumability and message redelivery (the `Last-Event-ID` header and SSE event IDs) from the Streamable HTTP transport. A broken response stream loses the in-flight request; to retry, clients send a new request with a new request ID ([SEP-2575](https://github.com/modelcontextprotocol/modelcontextprotocol/pull/2575)).

10. On Streamable HTTP, closing the SSE response stream now cancels the request. Servers **MUST** treat a client disconnect as [cancellation](/specification/2026-07-28/basic/patterns/cancellation), and no `notifications/cancelled` message is required or expected ([SEP-2575](https://github.com/modelcontextprotocol/modelcontextprotocol/pull/2575)).
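
The server-minted handles from change 1 might look like the minimal sketch below. The `CartTools` class, its two tools, and the `cart_id` argument are hypothetical; the point is only that state is looked up from an ordinary tool argument rather than from a connection or session header.

```python
import secrets
from typing import Any


class CartTools:
    """Hypothetical pair of tools that share state through an explicit handle."""

    def __init__(self) -> None:
        # Assumption: in-memory storage, for illustration only.
        self._carts: dict[str, list[str]] = {}

    def create_cart(self) -> dict[str, Any]:
        # The server mints an unguessable handle and returns it to the client.
        cart_id = secrets.token_urlsafe(16)
        self._carts[cart_id] = []
        return {"cart_id": cart_id}

    def add_item(self, cart_id: str, item: str) -> dict[str, Any]:
        # The handle arrives as a normal argument; no session is consulted.
        if cart_id not in self._carts:
            raise KeyError("unknown cart handle")
        self._carts[cart_id].append(item)
        return {"cart_id": cart_id, "count": len(self._carts[cart_id])}
```

A deployment with several server instances would keep this state in shared storage, and would likely also check that the caller is authorized to use the handle it presents.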
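
Changes 2 and 5 move per-connection settings into each request's `_meta`. A minimal sketch of both sides follows, assuming `_meta` sits under `params` and `clientInfo` has `name` and `version` fields. The helper names, the client identity, and the error message text are hypothetical; `-32022` is the `UnsupportedProtocolVersion` code listed under the minor changes.

```python
from typing import Any, Optional

PREFIX = "io.modelcontextprotocol/"
SUPPORTED_VERSIONS = {"2026-07-28"}  # assumption: this server supports one revision


def build_request(request_id: int, method: str, params: dict[str, Any],
                  log_level: Optional[str] = None) -> dict[str, Any]:
    """Client side (hypothetical helper): attach `_meta` to every request."""
    meta: dict[str, Any] = {
        PREFIX + "protocolVersion": "2026-07-28",
        PREFIX + "clientCapabilities": {},
        # Hypothetical identity; the name/version shape is an assumption.
        PREFIX + "clientInfo": {"name": "example-client", "version": "0.1.0"},
    }
    if log_level is not None:
        meta[PREFIX + "logLevel"] = log_level
    # Assumption: `_meta` is nested under `params`.
    return {"jsonrpc": "2.0", "id": request_id, "method": method,
            "params": {**params, "_meta": meta}}


def version_error(request: dict[str, Any]) -> Optional[dict[str, Any]]:
    """Server side: return an error response for an unsupported version, else None."""
    version = request["params"]["_meta"][PREFIX + "protocolVersion"]
    if version in SUPPORTED_VERSIONS:
        return None
    return {"jsonrpc": "2.0", "id": request["id"],
            "error": {"code": -32022, "message": "Unsupported protocol version"}}


def may_send_log_messages(request: dict[str, Any]) -> bool:
    """Server side: `notifications/message` is allowed only if a log level was sent."""
    return PREFIX + "logLevel" in request["params"]["_meta"]
```

Because both server checks read only the request itself, neither depends on an earlier handshake.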
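
The client side of changes 7 and 8 can be sketched as a retry loop. This sketch assumes that `inputRequests` and `inputResponses` are maps with matching keys, that `inputResponses` and an echoed `requestState` go in `params`, and that each retry uses a fresh request ID. The `send` and `fulfill` callbacks and the round limit are hypothetical.

```python
import itertools
from typing import Any, Callable

Json = dict[str, Any]
_request_ids = itertools.count(1)


def call_with_mrtr(send: Callable[[Json], Json], fulfill: Callable[[Json], Json],
                   method: str, params: Json, max_rounds: int = 5) -> Json:
    """Retry `method` until it completes.

    Hypothetical callbacks: `send` returns the result object of a request,
    and `fulfill` answers one input request (for example, by asking the user).
    """
    current = dict(params)
    for _ in range(max_rounds):
        # Assumption: every retry gets a new request ID.
        result = send({"jsonrpc": "2.0", "id": next(_request_ids),
                       "method": method, "params": current})
        # Servers on earlier protocol versions omit the field: treat as complete.
        result_type = result.get("resultType", "complete")
        if result_type == "complete":
            return result
        if result_type != "input_required":
            raise ValueError(f"unhandled resultType: {result_type}")
        # Rebuild from the original params and attach the answers.
        current = dict(params)
        # Assumption: responses reuse the keys of the requests they answer.
        current["inputResponses"] = {
            key: fulfill(req) for key, req in result.get("inputRequests", {}).items()
        }
        # Assumption: the server's opaque state is echoed back unchanged.
        if "requestState" in result:
            current["requestState"] = result["requestState"]
    raise RuntimeError("request did not complete within max_rounds")
```

The round limit is a defensive choice in this sketch, not a requirement stated above; it stops a misbehaving server from keeping the client in the loop indefinitely.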

## Minor changes

1. Add an `extensions` field to `ClientCapabilities` and `ServerCapabilities` to support optional [extensions](/extensions/overview) beyond the core protocol.
2. Document OpenTelemetry trace context propagation conventions for `_meta` keys (`traceparent`, `tracestate`, `baggage`) ([SEP-414](https://github.com/modelcontextprotocol/modelcontextprotocol/pull/414)).
3. Servers **SHOULD** return tools from `tools/list` in a deterministic order to enable client-side caching and improve LLM prompt cache hit rates.
4. Require standard MCP request headers (`Mcp-Method`, `Mcp-Name`) on Streamable HTTP POST requests, and add support for custom headers from tool parameters via `x-mcp-header` ([SEP-2243](https://github.com/modelcontextprotocol/modelcontextprotocol/pull/2243)).
5. Require `ttlMs` and `cacheScope` fields on results returned by `server/discover`, `tools/list`, `prompts/list`, `resources/list`, `resources/read`, and `resources/templates/list` via a new `CacheableResult` interface. `ttlMs` is a freshness hint (in milliseconds) allowing clients to cache responses and reduce polling; `cacheScope` (`"public"` or `"private"`) controls whether shared intermediaries may cache the response. Both fields complement existing `listChanged` notifications ([SEP-2549](https://github.com/modelcontextprotocol/modelcontextprotocol/pull/2549), [PR #2855](https://github.com/modelcontextprotocol/modelcontextprotocol/pull/2855)).
6. Change the resource-not-found error code from `-32002` to `-32602` (Invalid Params) to align with the JSON-RPC specification ([SEP-2164](https://github.com/modelcontextprotocol/modelcontextprotocol/pull/2164)).
7. Authorization servers **SHOULD** include the `iss` parameter in authorization responses per
   [RFC 9207](https://datatracker.ietf.org/doc/html/rfc9207), and MCP clients **MUST** validate a
   present `iss` against the recorded issuer before redeeming the authorization code. Clients
   **MUST** reject a response without `iss` if the authorization server advertises support for
   it, and **MUST NOT** use authorization server metadata whose `issuer` differs from the
   issuer identifier used to look it up
   ([SEP-2468](https://github.com/modelcontextprotocol/modelcontextprotocol/pull/2468)).
8. Require MCP clients to specify an appropriate `application_type` during Dynamic Client
   Registration to avoid OpenID Connect redirect URI conflicts
   ([SEP-837](https://github.com/modelcontextprotocol/modelcontextprotocol/pull/837)).
9. Clarify that client credentials are bound to the authorization server that issued them:
   clients **MUST** key persisted credentials by the issuer identifier, **MUST NOT** reuse them
   with a different authorization server, and **MUST** re-register when the authorization server
   changes ([SEP-2352](https://github.com/modelcontextprotocol/modelcontextprotocol/pull/2352)).
10. Loosen `inputSchema` and `outputSchema` to allow any JSON Schema 2020-12 keywords, and
    `structuredContent` to allow any JSON value. Add `$ref` resolution requirements and
    composition-keyword resource bounds
    ([SEP-2106](https://github.com/modelcontextprotocol/modelcontextprotocol/pull/2106)).
11. Remove `URLElicitationRequiredError` (`-32042`), the
    `notifications/elicitation/complete` notification, and the `elicitationId` field of URL
    mode elicitation requests, all introduced in `2025-11-25`. Servers return an
    `InputRequiredResult` instead of the error. Under the
    [Multi Round-Trip Requests](/specification/2026-07-28/basic/patterns/mrtr) pattern, the
    client learns the outcome of an out-of-band interaction by retrying the original
    request, so a server-initiated completion signal and the identifier used to
    correlate it no longer fit the protocol. Servers needing to correlate an
    elicitation across retries encode their own identifier in `requestState`
    ([SEP-2322](https://github.com/modelcontextprotocol/modelcontextprotocol/pull/2322), [PR #2891](https://github.com/modelcontextprotocol/modelcontextprotocol/pull/2891)).
12. Define an [error code allocation policy](/specification/2026-07-28/basic/index#error-codes)
    partitioning the JSON-RPC server-error range: `-32000` to `-32019` is
    legacy (existing SDK usage is grandfathered; no new codes), and `-32020` to `-32099` is
    reserved for the MCP specification. Renumber the error codes introduced in earlier drafts
    of this revision accordingly (`HeaderMismatch` `-32001` → `-32020`, `MissingRequiredClientCapability`
    `-32003` → `-32021`, `UnsupportedProtocolVersion` `-32004` → `-32022`), and add
    `HeaderMismatchError`, which previously existed only in transport prose, to the schema.
13. Add [refresh token guidance](/specification/2026-07-28/basic/authorization#refresh-tokens): clients that want
    refresh tokens **SHOULD** list `refresh_token` in their `grant_types` metadata, and MCP
    servers **SHOULD NOT** include `offline_access` in the `WWW-Authenticate` scope or in
    their Protected Resource Metadata
    ([SEP-2207](https://github.com/modelcontextprotocol/modelcontextprotocol/pull/2207)).
14. Clarify scope accumulation in the
    [step-up authorization flow](/specification/2026-07-28/basic/authorization#step-up-authorization-flow):
    clients request the union of their previously requested scopes and the newly challenged
    scopes, and servers are not required to include previously granted scopes in a challenge
    ([SEP-2350](https://github.com/modelcontextprotocol/modelcontextprotocol/pull/2350)).
15. Specify that MCP uses the default `oauth-authorization-server` well-known URI suffix from
    [RFC 8414](https://datatracker.ietf.org/doc/html/rfc8414#section-3.1) for
    [authorization server metadata discovery](/specification/2026-07-28/basic/authorization/authorization-server-discovery#authorization-server-metadata-discovery)
    ([SEP-2351](https://github.com/modelcontextprotocol/modelcontextprotocol/pull/2351)).
16. Define HTTP status codes for protocol errors on Streamable HTTP. Servers **MUST** return
    `404 Not Found` for a method they do not implement, and `400 Bad Request` for a request that
    lacks a required `_meta` field or needs a client capability that was not declared
    ([SEP-2575](https://github.com/modelcontextprotocol/modelcontextprotocol/pull/2575)).
17. Clarify that an empty string is a valid
    [pagination](/specification/2026-07-28/server/utilities/pagination) cursor: clients
    **MUST NOT** treat it as the end of results
    ([PR #1942](https://github.com/modelcontextprotocol/modelcontextprotocol/pull/1942)).
18. Servers **MUST** sanitize file paths to prevent directory traversal attacks when serving
    `file://` [resources](/specification/2026-07-28/server/resources#security-considerations)
    ([PR #2465](https://github.com/modelcontextprotocol/modelcontextprotocol/pull/2465)).
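
One way to honor the `ttlMs` and `cacheScope` fields from change 5 is sketched below. The `ResultCache` class, its `shared` flag, and the string cache key are hypothetical. Freshness is measured from the moment a result is received, so call `put` as soon as the result arrives.

```python
import time
from typing import Any, Callable, Optional


class ResultCache:
    """Hypothetical cache; `shared=True` models a shared intermediary."""

    def __init__(self, shared: bool, clock: Callable[[], float] = time.monotonic) -> None:
        self._shared = shared
        self._clock = clock  # returns seconds
        self._entries: dict[str, tuple[float, dict[str, Any]]] = {}

    def put(self, key: str, result: dict[str, Any]) -> bool:
        # A shared intermediary stores only results scoped as "public".
        if self._shared and result["cacheScope"] != "public":
            return False
        # The freshness window starts when the result is received.
        expires_at = self._clock() + result["ttlMs"] / 1000
        self._entries[key] = (expires_at, result)
        return True

    def get(self, key: str) -> Optional[dict[str, Any]]:
        entry = self._entries.get(key)
        if entry is None or self._clock() >= entry[0]:
            return None  # missing or stale: the caller should refetch
        return entry[1]

    def invalidate(self, key: str) -> None:
        # Call this when a list-changed notification arrives before expiry.
        self._entries.pop(key, None)
```

The `invalidate` method reflects how the two mechanisms complement each other: the TTL bounds staleness, and a notification can end it early.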
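
The client-side authorization rules in changes 7 and 14 might be checked as follows. This is a minimal sketch: the function names are hypothetical, the `authorization_response_iss_parameter_supported` metadata key comes from RFC 9207 rather than from this changelog, and the response is assumed to arrive as query parameters on the redirect URL.

```python
from typing import Any
from urllib.parse import parse_qs, urlsplit


def check_authorization_response(redirect_url: str, recorded_issuer: str,
                                 metadata: dict[str, Any]) -> None:
    """Hypothetical helper: raise unless the authorization code is safe to redeem."""
    # Metadata must describe the issuer that was used to look it up.
    if metadata.get("issuer") != recorded_issuer:
        raise ValueError("metadata issuer mismatch")
    # Assumption: the response is delivered in the query string.
    query = parse_qs(urlsplit(redirect_url).query, keep_blank_values=True)
    iss = query.get("iss")
    if iss is None:
        # A missing `iss` is acceptable only if support was not advertised (RFC 9207 key).
        if metadata.get("authorization_response_iss_parameter_supported", False):
            raise ValueError("iss missing from authorization response")
        return
    # Exact string comparison; a repeated `iss` parameter is also rejected.
    if iss != [recorded_issuer]:
        raise ValueError("iss does not match the recorded issuer")


def step_up_scopes(previous: str, challenged: str) -> str:
    """Hypothetical helper: union of space-delimited scopes, keeping first-seen order."""
    return " ".join(dict.fromkeys(previous.split() + challenged.split()))
```

Taking the union on the client matters because the challenge may omit scopes that were granted earlier; requesting only the challenged scopes could drop them.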
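
Change 16 pairs protocol errors with HTTP status codes, which a server might apply before dispatch as in this sketch. The method table and the order of the checks are assumptions; `-32602` (Invalid params) is the code the specification requires for a missing required `_meta` field, `-32601` is the standard JSON-RPC "Method not found" code, and `-32021` is `MissingRequiredClientCapability` from change 12.

```python
from typing import Any, Optional

PREFIX = "io.modelcontextprotocol/"
REQUIRED_META = (PREFIX + "protocolVersion", PREFIX + "clientCapabilities")

# Hypothetical table: implemented method -> client capabilities it needs.
METHODS: dict[str, set[str]] = {"server/discover": set(), "tools/list": set(), "tools/call": {"elicitation"}}


def precheck(request: dict[str, Any]) -> Optional[tuple[int, int]]:
    """Return (HTTP status, JSON-RPC error code), or None if dispatch may proceed."""
    # `_meta` is nested under `params`.
    meta = request.get("params", {}).get("_meta", {})
    if any(key not in meta for key in REQUIRED_META):
        return 400, -32602  # Invalid params for missing required `_meta` fields
    method = request["method"]
    if method not in METHODS:
        return 404, -32601  # Method not found
    declared = set(meta[PREFIX + "clientCapabilities"])
    if not METHODS[method] <= declared:
        return 400, -32021  # MissingRequiredClientCapability
    return None
```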
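
Change 17 rules out a common shortcut: testing the cursor for truthiness. A minimal sketch, assuming the `cursor` and `nextCursor` field names from earlier revisions and a hypothetical `fetch_page` callback:

```python
from typing import Any, Callable


def list_all(fetch_page: Callable[[dict[str, Any]], dict[str, Any]],
             field: str) -> list[Any]:
    """Collect `field` across pages; `fetch_page` is a hypothetical callback."""
    items: list[Any] = []
    params: dict[str, Any] = {}
    while True:
        page = fetch_page(params)
        items.extend(page[field])
        # Assumption: the field names are `nextCursor` and `cursor`.
        cursor = page.get("nextCursor")
        # Compare with None: `if not cursor` would wrongly stop on "".
        if cursor is None:
            return items
        params = {"cursor": cursor}
```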
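
One possible way to meet the sanitization requirement in change 18 is to decode the URI path, resolve it, and confirm it stays inside an allowed directory. The sketch assumes POSIX paths and Python 3.9 or later; the function name and the single `root` directory are hypothetical.

```python
from pathlib import Path
from urllib.parse import unquote, urlsplit


def resolve_file_uri(uri: str, root: Path) -> Path:
    """Hypothetical helper: map a `file://` URI to a path confined to `root`."""
    parts = urlsplit(uri)
    if parts.scheme != "file" or parts.netloc not in ("", "localhost"):
        raise ValueError("not a local file URI")
    # Decode first so that "%2e%2e" is treated as "..", then collapse
    # ".." segments and symlinks. Assumption: POSIX-style paths.
    candidate = Path(unquote(parts.path)).resolve()
    # Compare path components, so "/srv/data-other" is not inside "/srv/data".
    if not candidate.is_relative_to(root.resolve()):
        raise PermissionError("path escapes the served directory")
    return candidate
```

The check happens before the file is opened, so it does not by itself protect against a symlink that is swapped in between the two steps.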

## Deprecated

Features listed here remain part of the specification but are scheduled for removal under the [feature lifecycle and deprecation policy](/community/feature-lifecycle). New implementations should not adopt them. The [deprecated features registry](/specification/2026-07-28/deprecated) tracks every feature currently in the Deprecated state.

1. Deprecate the Roots, Sampling, and Logging features
   ([SEP-2577](https://github.com/modelcontextprotocol/modelcontextprotocol/pull/2577)).
   These features remain fully functional during the deprecation window, but new
   implementations should not add support for them. Suggested migrations: pass
   directories or files via tool parameters, resource URIs, or server
   configuration instead of Roots; integrate directly with LLM provider APIs
   instead of Sampling; log to `stderr` (stdio) or use OpenTelemetry instead of
   Logging.

2. Reclassify the HTTP+SSE transport (deprecated since protocol version
   `2025-03-26`) as Deprecated under the feature lifecycle policy
   ([SEP-2596](https://github.com/modelcontextprotocol/modelcontextprotocol/pull/2596)).
   Migrate to [Streamable HTTP](/specification/2026-07-28/basic/transports/streamable-http).

3. Reclassify the `includeContext` values `"thisServer"` and `"allServers"`
   (soft-deprecated since protocol version `2025-11-25`) as Deprecated
   ([SEP-2596](https://github.com/modelcontextprotocol/modelcontextprotocol/pull/2596)).
   Omit the field or use `"none"`; these values will be removed no later than
   the Sampling feature itself.

4. Deprecate the OAuth 2.0 Dynamic Client Registration Protocol
   ([RFC 7591](https://datatracker.ietf.org/doc/html/rfc7591)) as a client registration
   mechanism in favor of
   [Client ID Metadata Documents](/specification/2026-07-28/basic/authorization/client-registration#client-id-metadata-documents)
   ([PR #2858](https://github.com/modelcontextprotocol/modelcontextprotocol/pull/2858)).
   It remains available for backward compatibility with authorization servers that do
   not support Client ID Metadata Documents.

## Other schema changes

1. `schema.json` now types `minimum`, `maximum`, and `default` as `number`, matching their TypeScript definitions, rather than restricting them to `integer`. The earlier mismatch was caused by running the generator with `--defaultNumberType integer` ([PR #2710](https://github.com/modelcontextprotocol/modelcontextprotocol/pull/2710)).

## Governance and process updates

1. Adopt a specification
   [feature lifecycle and deprecation policy](/community/feature-lifecycle)
   defining the Active, Deprecated, and Removed feature states, a minimum
   twelve-month deprecation window, and a
   [registry of deprecated features](/specification/2026-07-28/deprecated)
   ([SEP-2596](https://github.com/modelcontextprotocol/modelcontextprotocol/pull/2596)).

## Process changes

1. Formalize the PR-based SEP workflow, with Markdown files in the `seps/` directory, PR-derived numbering, sponsor responsibilities, and status management via PR labels ([SEP-1850](https://github.com/modelcontextprotocol/specification/pull/1850)).

## Full changelog

For a complete list of changes since the previous protocol revision,
[see GitHub](https://github.com/modelcontextprotocol/specification/compare/2025-11-25...2026-07-28).