# Deprecated Features
Source: https://modelcontextprotocol.io/specification/2026-07-28/deprecated

This page is the registry of specification features that are currently in the
**Deprecated** state under the
[feature lifecycle and deprecation policy](/community/feature-lifecycle)
([SEP-2596](https://github.com/modelcontextprotocol/modelcontextprotocol/pull/2596)).

A Deprecated feature remains part of the specification but is scheduled for
removal: new implementations **SHOULD NOT** adopt it, and existing
implementations **SHOULD** migrate before the feature's earliest removal. The
earliest removal marks when a feature becomes *eligible* for removal; the
actual removal is a Core Maintainer decision taken during release preparation
and may happen later.
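
The distinction between eligibility and actual removal can be expressed as two
small checks. This is a minimal sketch, assuming the earliest removal has the
form "first revision released on or after a date"; the function names and the
release dates are hypothetical and are not part of the specification.

```python
from datetime import date
from typing import Iterable, Optional


def first_eligible_release(
    threshold: date, release_dates: Iterable[date]
) -> Optional[date]:
    """Hypothetical helper: earliest release on or after the threshold, if any."""
    return min((d for d in release_dates if d >= threshold), default=None)


def is_removed_in(release: date, threshold: date, maintainers_decided: bool) -> bool:
    """Hypothetical helper: removal needs eligibility plus an explicit decision."""
    return release >= threshold and maintainers_decided


# Assumption: these release dates are invented for illustration only.
releases = [date(2027, 3, 1), date(2027, 9, 15), date(2028, 2, 1)]
threshold = date(2027, 7, 28)

eligible = first_eligible_release(threshold, releases)  # date(2027, 9, 15)

# Eligible, but with no maintainer decision the feature stays Deprecated.
removed = is_removed_in(eligible, threshold, maintainers_decided=False)  # False
```

Because the decision can come at the first eligible revision, that revision is
the safe deadline to plan a migration against.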

This registry is a derived view. The per-feature deprecation notices and
changelog entries are the normative records, and this page is kept consistent
with them.

## Deprecated

| Feature | Deprecation SEP or PR | Deprecated in | Migration path | Earliest removal |
| - | - | - | - | - |
| [Roots](/specification/2026-07-28/client/roots) | [SEP-2577](https://github.com/modelcontextprotocol/modelcontextprotocol/pull/2577) | `2026-07-28` | Pass directories or files via tool parameters, resource URIs, or server configuration | First revision released on or after 2027-07-28 |
| [Sampling](/specification/2026-07-28/client/sampling) | [SEP-2577](https://github.com/modelcontextprotocol/modelcontextprotocol/pull/2577) | `2026-07-28` | Integrate directly with LLM provider APIs | First revision released on or after 2027-07-28 |
| [Logging](/specification/2026-07-28/server/utilities/logging) | [SEP-2577](https://github.com/modelcontextprotocol/modelcontextprotocol/pull/2577) | `2026-07-28` | Log to `stderr` for stdio transports; use [OpenTelemetry](https://opentelemetry.io/) for observability | First revision released on or after 2027-07-28 |
| [Dynamic Client Registration](/specification/2026-07-28/basic/authorization/client-registration#dynamic-client-registration) | [PR #2858](https://github.com/modelcontextprotocol/modelcontextprotocol/pull/2858) | `2026-07-28` | [Client ID Metadata Documents](/specification/2026-07-28/basic/authorization/client-registration#client-id-metadata-documents) | First revision released on or after 2027-07-28 |
| `includeContext: "thisServer"` / `"allServers"` ([Sampling](/specification/2026-07-28/client/sampling#capabilities)) | [SEP-2596](https://github.com/modelcontextprotocol/modelcontextprotocol/pull/2596) | `2025-11-25` | Omit the field or use `"none"` | Follows Sampling ([SEP-2577](https://github.com/modelcontextprotocol/modelcontextprotocol/pull/2577)) |
| [HTTP+SSE transport](/specification/2024-11-05/basic/transports#http-with-sse) | [SEP-2596](https://github.com/modelcontextprotocol/modelcontextprotocol/pull/2596) | `2025-03-26` | [Streamable HTTP](/specification/2026-07-28/basic/transports/streamable-http) | First revision released on or after 2026-09-03 |
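
The Roots and Logging migration paths can be combined in one small server-side
handler: the directory arrives as a tool parameter, an allowed base directory
comes from server configuration, and diagnostics go to `stderr`. This is a
minimal sketch using only the Python standard library (3.9 or later); the
`list_files` tool, its `directory` parameter, the `allowed_base` setting, and
the logger name are hypothetical.

```python
import logging
import sys
from pathlib import Path

# Over stdio, stdout carries protocol messages, so logs are sent to stderr.
logger = logging.getLogger("example-server")  # hypothetical logger name
logger.setLevel(logging.INFO)
logger.propagate = False
logger.addHandler(logging.StreamHandler(sys.stderr))

# Hypothetical tool: the caller names the directory instead of exposing Roots.
LIST_FILES_TOOL = {
    "name": "list_files",
    "description": "List the entries of a directory.",
    "inputSchema": {
        "type": "object",
        "properties": {"directory": {"type": "string"}},
        "required": ["directory"],
    },
}


def list_files(arguments: dict, allowed_base: Path) -> list:
    """Hypothetical handler; allowed_base is assumed to come from server config."""
    base = allowed_base.resolve()
    # resolve() collapses ".." segments and follows symlinks before the check.
    target = (base / arguments["directory"]).resolve()
    if not target.is_relative_to(base):
        raise PermissionError(f"{target} is outside the configured base")
    logger.info("listing %s", target)
    return sorted(entry.name for entry in target.iterdir())
```

The containment check is a design choice of this sketch: a path supplied as a
tool argument is untrusted input, so the server limits it to a directory it was
configured to serve.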

The HTTP+SSE transport and the `includeContext` values were already described
as deprecated before the lifecycle policy existed; SEP-2596 reclassifies them
as Deprecated under its [transition provisions](/seps/2596-spec-feature-lifecycle-and-deprecation#transition).
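
For code that still issues sampling requests, the `includeContext` migration
amounts to dropping the two deprecated values. This is a minimal sketch,
assuming the request parameters are held in a plain dictionary; the helper name
and the sample values are hypothetical.

```python
DEPRECATED_INCLUDE_CONTEXT = {"thisServer", "allServers"}


def drop_deprecated_include_context(params: dict) -> dict:
    """Hypothetical helper: return a copy without deprecated includeContext values."""
    migrated = dict(params)  # shallow copy; the caller's dict is left unchanged
    if migrated.get("includeContext") in DEPRECATED_INCLUDE_CONTEXT:
        # Omit the field; setting it to "none" is the other listed option.
        del migrated["includeContext"]
    return migrated


# Assumption: sample parameters invented for illustration only.
legacy = {
    "messages": [{"role": "user", "content": {"type": "text", "text": "Hello"}}],
    "maxTokens": 100,
    "includeContext": "thisServer",
}
updated = drop_deprecated_include_context(legacy)  # no "includeContext" key
```

A server that relied on the client attaching context would likely need to place
that context in the messages itself. Since Sampling is also Deprecated, this is
an interim step on the way to calling an LLM provider API directly.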

## Removed

No features have been removed under this policy yet. When a Deprecated feature
is removed, its row moves to this section with a link to the changelog entry
recording the removal.