# Specification
Source: https://modelcontextprotocol.io/specification/2026-07-28/index

[Model Context Protocol](https://modelcontextprotocol.io) (MCP) is an open protocol that
enables seamless integration between LLM applications and external data sources and
tools. Whether you're building an AI-powered IDE, enhancing a chat interface, or creating
custom AI workflows, MCP provides a standardized way to connect LLMs with the context
they need.

This specification defines the authoritative protocol requirements, based on the
TypeScript schema in
[schema.ts](https://github.com/modelcontextprotocol/specification/blob/main/schema/2026-07-28/schema.ts).

For implementation guides and examples, visit
[modelcontextprotocol.io](https://modelcontextprotocol.io).

The key words "MUST", "MUST NOT", "REQUIRED", "SHALL", "SHALL NOT", "SHOULD", "SHOULD
NOT", "RECOMMENDED", "NOT RECOMMENDED", "MAY", and "OPTIONAL" in this document are to be
interpreted as described in [BCP 14](https://datatracker.ietf.org/doc/html/bcp14)
\[[RFC2119](https://datatracker.ietf.org/doc/html/rfc2119)]
\[[RFC8174](https://datatracker.ietf.org/doc/html/rfc8174)] when, and only when, they
appear in all capitals, as shown here.

## Overview

MCP provides a standardized way for applications to:

* Share contextual information with language models
* Expose tools and capabilities to AI systems
* Build composable integrations and workflows

The protocol uses [JSON-RPC](https://www.jsonrpc.org/) 2.0 messages to establish
communication between:

* **Hosts**: LLM applications that initiate connections
* **Clients**: Connectors within the host application
* **Servers**: Services that provide context and capabilities
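
The three roles above can be sketched as follows. The message shapes and the `-32601`
error code come from JSON-RPC 2.0. The `example/echo` method, the `ExampleClient` class,
the one-client-per-server layout, and the in-process function standing in for a transport
are assumptions made for illustration.

```typescript
// JSON-RPC 2.0 request and response shapes.
interface RpcRequest {
  jsonrpc: "2.0";
  id: number | string;
  method: string;
  params?: Record<string, unknown>;
}

type RpcResponse =
  | { jsonrpc: "2.0"; id: number | string; result: unknown }
  | { jsonrpc: "2.0"; id: number | string; error: { code: number; message: string } };

// Assumption: a server is modeled as JSON text in, JSON text out (no real transport).
type ExampleServer = (message: string) => string;

// Server: answers the hypothetical "example/echo" method and rejects anything else.
const echoServer: ExampleServer = (message) => {
  const req = JSON.parse(message) as RpcRequest;
  const res: RpcResponse =
    req.method === "example/echo"
      ? { jsonrpc: "2.0", id: req.id, result: req.params ?? {} }
      : { jsonrpc: "2.0", id: req.id, error: { code: -32601, message: "Method not found" } };
  return JSON.stringify(res);
};

// Client (hypothetical class): a connector that assigns ids and talks to one server.
class ExampleClient {
  private nextId = 1;
  private readonly server: ExampleServer;

  constructor(server: ExampleServer) {
    this.server = server;
  }

  request(method: string, params: Record<string, unknown> = {}): RpcResponse {
    const req: RpcRequest = { jsonrpc: "2.0", id: this.nextId++, method, params };
    return JSON.parse(this.server(JSON.stringify(req))) as RpcResponse;
  }
}

// Host: owns the clients and initiates the exchange.
const hostClients = { echo: new ExampleClient(echoServer) };
console.log(JSON.stringify(hostClients.echo.request("example/echo", { text: "hi" })));
// prints {"jsonrpc":"2.0","id":1,"result":{"text":"hi"}}
```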

MCP takes some inspiration from the
[Language Server Protocol](https://microsoft.github.io/language-server-protocol/), which
standardizes how to add support for programming languages across a whole ecosystem of
development tools. In a similar way, MCP standardizes how to integrate additional context
and tools into the ecosystem of AI applications.

## Key Details

### Base Protocol

* [JSON-RPC](https://www.jsonrpc.org/) message format
* Stateless, self-contained requests
* Per-request capability negotiation
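
A minimal sketch of what statelessness implies for a server: its decision depends only
on the request in hand. Client capabilities travel in `params._meta` under the
`io.modelcontextprotocol/clientCapabilities` key. The `example/run` method is
hypothetical; the schema defines the full wire format.

```typescript
interface SelfContainedRequest {
  jsonrpc: "2.0";
  id: number;
  method: string;
  // Per-request capabilities are carried in the request's _meta field.
  params: { _meta: { "io.modelcontextprotocol/clientCapabilities": Record<string, object> } };
}

// A pure function of the request: nothing is remembered between calls.
function chooseStrategy(req: SelfContainedRequest): "ask-user" | "use-default" {
  return "elicitation" in req.params._meta["io.modelcontextprotocol/clientCapabilities"] ? "ask-user" : "use-default";
}

// Builds a request for the hypothetical "example/run" method.
function makeRequest(id: number, capabilities: Record<string, object>): SelfContainedRequest {
  return { jsonrpc: "2.0", id, method: "example/run", params: { _meta: { "io.modelcontextprotocol/clientCapabilities": capabilities } } };
}

console.log(chooseStrategy(makeRequest(1, { elicitation: {} }))); // prints "ask-user"
// The capability declared on request 1 does not carry over to request 2.
console.log(chooseStrategy(makeRequest(2, {}))); // prints "use-default"
```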

### Features

Servers may offer any of the following features to clients:

* **Resources**: Context and data, for the user or the AI model to use
* **Prompts**: Templated messages and workflows for users
* **Tools**: Functions for the AI model to execute
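
One way to see the difference between the three features is a toy dispatcher: a resource
is read, a prompt is filled in, and a tool is run. The method names are assumed here, the
results are simplified to strings, and the sample entries (`file:///notes.txt`,
`summarize`, `add`) are hypothetical.

```typescript
type Args = Record<string, unknown>;

// Hypothetical catalog, one table per server feature.
const resourceTable: Record<string, string> = { "file:///notes.txt": "Ship on Friday." };
const promptTable: Record<string, (args: Args) => string> = {
  summarize: (args) => `Summarize this text: ${String(args.text)}`,
};
const toolTable: Record<string, (args: Args) => string> = {
  add: (args) => String(Number(args.x) + Number(args.y)),
};

// Returns an own entry of the table, or throws if the key is unknown.
function lookup<T>(table: Record<string, T>, key: string): T {
  if (!Object.prototype.hasOwnProperty.call(table, key)) {
    throw new Error(`Not found: ${key}`);
  }
  return table[key];
}

// Assumption: method names; real results are structured objects, not strings.
function dispatch(method: string, key: string, args: Args = {}): string {
  switch (method) {
    case "resources/read":
      return lookup(resourceTable, key); // data, returned as is
    case "prompts/get":
      return lookup(promptTable, key)(args); // template, filled with arguments
    case "tools/call":
      return lookup(toolTable, key)(args); // function, executed
    default:
      throw new Error(`Method not found: ${method}`);
  }
}

console.log(dispatch("tools/call", "add", { x: 2, y: 3 })); // prints "5"
```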

Clients may offer the following feature to servers:

* **Elicitation**: Server requests for additional information from users
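
The control flow of elicitation might look like the sketch below: the server
reports missing input and the client retries the original request with the user's answer
in `inputResponses`. The user's reply uses the `action` and `content` fields of an
elicitation result. All type names, the `bookTable` operation, and the retry loop are
hypothetical and do not describe the wire format.

```typescript
// Hypothetical shape for the server's outcome.
type Outcome =
  | { kind: "done"; text: string }
  | { kind: "needsInput"; message: string; field: string };
// The user's reply: accept with content, decline, or cancel.
type UserReply =
  | { action: "accept"; content: Record<string, string> }
  | { action: "decline" }
  | { action: "cancel" };

// Server side (hypothetical operation): asks for the one value it is missing
// and handles accept, decline, and cancel.
function bookTable(
  args: Record<string, string>,
  inputResponses: Record<string, UserReply>,
): Outcome {
  const reply: UserReply | undefined = inputResponses.partySize;
  if (reply?.action === "decline") return { kind: "done", text: "Declined by user" };
  if (reply?.action === "cancel") return { kind: "done", text: "Cancelled by user" };
  const partySize = args.partySize ?? reply?.content.partySize;
  if (partySize === undefined) {
    return { kind: "needsInput", message: "How many people?", field: "partySize" };
  }
  return { kind: "done", text: `Booked for ${partySize}` };
}

// Client side: the request is resent with the user's reply in inputResponses.
function runBooking(
  args: Record<string, string>,
  askUser: (message: string) => UserReply,
): string {
  let inputResponses: Record<string, UserReply> = {};
  for (;;) {
    const outcome: Outcome = bookTable(args, inputResponses);
    if (outcome.kind === "done") return outcome.text;
    inputResponses = { [outcome.field]: askUser(outcome.message) };
  }
}

console.log(runBooking({}, () => ({ action: "accept", content: { partySize: "4" } }))); // prints "Booked for 4"
```

The question reaches the user only through the client, which lets the user decline.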

### Additional Utilities

* Progress tracking
* Cancellation
* Subscriptions
* Completion
* Pagination
* Caching
* Error reporting
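
As one example from this list, pagination can be sketched as a cursor loop. The
cursor-based design, the `items` and `nextCursor` field names, the page size, and the
offset encoding are assumptions made for illustration.

```typescript
// Assumption: field names; an absent nextCursor marks the last page.
interface Page<T> {
  items: T[];
  nextCursor?: string;
}

const PAGE_SIZE = 2; // hypothetical, chosen by the server
const catalog = ["a", "b", "c", "d", "e"];

// Server side: encodes the next offset as the cursor (an arbitrary choice).
function listPage(cursor?: string): Page<string> {
  const start = cursor === undefined ? 0 : Number(cursor);
  const end = start + PAGE_SIZE;
  return {
    items: catalog.slice(start, end),
    nextCursor: end < catalog.length ? String(end) : undefined,
  };
}

// Client side: passes each cursor back unchanged until none is returned.
function listAll<T>(fetchPage: (cursor?: string) => Page<T>): T[] {
  const all: T[] = [];
  let cursor: string | undefined = undefined;
  do {
    const page: Page<T> = fetchPage(cursor);
    all.push(...page.items);
    cursor = page.nextCursor;
  } while (cursor !== undefined);
  return all;
}

console.log(listAll(listPage).join(",")); // prints "a,b,c,d,e"
```

Because the client never parses the cursor, the server can change its encoding freely.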

### Extensions

Beyond the core protocol, MCP defines optional [extensions](/extensions/overview)
that add modular, specialized, or experimental functionality. Extensions are always
opt-in and require explicit support from both client and server. Support is
[negotiated through capabilities](/extensions/overview#negotiation) that clients declare
on each request and servers declare in their `server/discover` result.
Notable extensions include:

* **[Tasks](/extensions/tasks/overview)**: Asynchronous execution of long-running
  operations, with polling, mid-flight input, and durable handles
* **[Skills over MCP](/extensions/skills/overview)**: Rich, structured
  instructions for agent workflows, discovered and consumed through MCP
* **[MCP Apps](/extensions/apps/overview)**: Interactive UI elements (charts, forms,
  video players) rendered inline within conversations
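
The opt-in rule amounts to an intersection: an extension is usable only when both sides
declare it. A minimal sketch, assuming each side lists extensions in a map keyed by
identifier; the `example/*` identifiers and the map shape are hypothetical.

```typescript
// Assumption: extension identifier -> extension-specific settings.
type ExtensionMap = Record<string, object>;

// Keeps only the identifiers declared by both the client and the server.
function usableExtensions(client: ExtensionMap, server: ExtensionMap): string[] {
  return Object.keys(client).filter((id) =>
    Object.prototype.hasOwnProperty.call(server, id),
  );
}

// Hypothetical values taken from a server/discover result.
const serverDeclared: ExtensionMap = { "example/tasks": {}, "example/skills": {} };
// Hypothetical values declared by the client on a single request.
const clientDeclared: ExtensionMap = { "example/tasks": {}, "example/apps": {} };

console.log(usableExtensions(clientDeclared, serverDeclared).join(",")); // prints "example/tasks"
```

Since clients declare capabilities on each request, the usable set can differ from one
request to the next.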

## Security and Trust & Safety

The Model Context Protocol enables powerful capabilities through arbitrary data access
and code execution paths. With this power come important security and trust
considerations that all implementors must carefully address.

### Key Principles

1. **User Consent and Control**
   * Users must understand and explicitly consent to all data access and operations
   * Users must retain control over what data is shared and what actions are taken
   * Implementors should provide clear UIs for reviewing and authorizing activities

2. **Data Privacy**
   * Hosts must obtain explicit user consent before exposing user data to servers
   * Hosts must not transmit resource data elsewhere without user consent
   * User data should be protected with appropriate access controls

3. **Tool Safety**
   * Tools represent arbitrary code execution and must be treated with appropriate
     caution
     * In particular, descriptions of tool behavior, such as annotations, should be
       considered untrusted unless obtained from a trusted server
   * Hosts must obtain explicit user consent before invoking any tool
   * Users should understand what each tool does before authorizing its use
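
The tool safety principles above could be applied in a host roughly as follows. The
`serverTrusted` flag, the callbacks, and the prompt wording are assumptions, not
requirements of this specification.

```typescript
interface ToolInfo {
  name: string;
  annotations?: { readOnlyHint?: boolean };
}

// Labels the server's claim as unverified unless the server is trusted.
function consentPrompt(tool: ToolInfo, serverTrusted: boolean): string {
  let note = "may modify data";
  if (tool.annotations?.readOnlyHint) {
    note = serverTrusted ? "read-only" : "claims to be read-only (unverified)";
  }
  return `Allow tool "${tool.name}"? Behavior: ${note}`;
}

// Always asks first: annotations change the wording, never whether consent is required.
function invokeWithConsent(
  tool: ToolInfo,
  serverTrusted: boolean, // hypothetical flag set by host policy
  askUser: (question: string) => boolean,
  invoke: () => string,
): string | undefined {
  return askUser(consentPrompt(tool, serverTrusted)) ? invoke() : undefined;
}

const searchTool: ToolInfo = { name: "search", annotations: { readOnlyHint: true } };
console.log(consentPrompt(searchTool, false));
// prints: Allow tool "search"? Behavior: claims to be read-only (unverified)
```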

### Implementation Guidelines

While MCP itself cannot enforce these security principles at the protocol level,
implementors **SHOULD**:

1. Build robust consent and authorization flows into their applications
2. Provide clear documentation of security implications
3. Implement appropriate access controls and data protections
4. Follow security best practices in their integrations
5. Consider privacy implications in their feature designs
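
One possible starting point for the consent and access control guidelines is a
default-deny store of user grants. This is a sketch only: `ConsentStore`,
`shareWithServer`, the in-memory storage, and the per-server, per-URI granularity are all
assumptions.

```typescript
interface Grant {
  server: string;
  uri: string;
}

// Hypothetical in-memory record of what the user has approved.
class ConsentStore {
  private grants: Grant[] = [];

  grant(server: string, uri: string): void {
    this.grants.push({ server, uri });
  }

  revoke(server: string, uri: string): void {
    this.grants = this.grants.filter((g) => g.server !== server || g.uri !== uri);
  }

  // Default deny: only an exact server and URI match is allowed.
  allows(server: string, uri: string): boolean {
    return this.grants.some((g) => g.server === server && g.uri === uri);
  }
}

// Hypothetical helper: reads the data only after the consent check passes.
function shareWithServer(
  store: ConsentStore,
  server: string,
  uri: string,
  read: (uri: string) => string,
): string {
  if (!store.allows(server, uri)) {
    throw new Error(`No consent to share ${uri} with ${server}`);
  }
  return read(uri);
}

const consent = new ConsentStore();
consent.grant("server-a", "file:///notes.txt");
console.log(consent.allows("server-a", "file:///notes.txt")); // prints true
console.log(consent.allows("server-b", "file:///notes.txt")); // prints false
```

Scoping each grant to one server keeps consent for one destination from covering another,
and `revoke` leaves the user in control afterward.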

## Learn More

Explore the detailed specification for each protocol component:

* [Architecture](/specification/2026-07-28/architecture)
* [Base Protocol](/specification/2026-07-28/basic)
* [Server Features](/specification/2026-07-28/server)
* [Client Features](/specification/2026-07-28/client/elicitation)
* [Contributing](/community/contributing)