# Schema Reference
Source: https://modelcontextprotocol.io/specification/2026-07-28/schema

## JSON-RPC

### `JSONRPCErrorResponse`

interface JSONRPCErrorResponse \{\
  [jsonrpc](#jsonrpcerrorresponse-jsonrpc): "2.0";\
  [id](#jsonrpcerrorresponse-id)?: [RequestId](#requestid);\
  [error](#jsonrpcerrorresponse-error): [Error](#error);\
}A response to a request that indicates an error occurred.  jsonrpc: "2.0"[Permalink](#jsonrpcerrorresponse-jsonrpc)  id?: RequestId[Permalink](#jsonrpcerrorresponse-id)  error: Error[Permalink](#jsonrpcerrorresponse-error)&#x20;

### `JSONRPCMessage`

JSONRPCMessage: [JSONRPCRequest](#jsonrpcrequest) | [JSONRPCNotification](#jsonrpcnotification) | [JSONRPCResponse](#jsonrpcresponse)

Refers to any valid JSON-RPC object that can be decoded off the wire or encoded to be sent.
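
The members of this union share no tag field, so a receiver has to tell them apart by which properties are present. A minimal sketch follows; `classifyMessage` and `MessageKind` are hypothetical names, and the function checks only the distinguishing fields rather than validating the full schema.

```typescript
// Hypothetical labels for the shapes a JSONRPCMessage can take.
type MessageKind = "request" | "notification" | "result" | "error";

// Hypothetical helper: classifies a decoded object by the fields it carries.
function classifyMessage(msg: Record<string, unknown>): MessageKind | undefined {
  if (msg.jsonrpc !== "2.0") return undefined;
  if (typeof msg.method === "string") {
    // Requests carry an `id`; notifications do not.
    return "id" in msg ? "request" : "notification";
  }
  // `id` is optional on error responses, so it is not checked here.
  if ("error" in msg) return "error";
  if ("result" in msg && "id" in msg) return "result";
  return undefined;
}
```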

### `JSONRPCNotification`

interface JSONRPCNotification \{\
  [method](#jsonrpcnotification-method): string;\
  [params](#jsonrpcnotification-params)?: \{ \[key: string]: any };\
  [jsonrpc](#jsonrpcnotification-jsonrpc): "2.0";\
}A notification which does not expect a response.  method: string[Permalink](#jsonrpcnotification-method)  Inherited from Notification.method params?: \{ \[key: string]: any }[Permalink](#jsonrpcnotification-params)  Inherited from Notification.params jsonrpc: "2.0"[Permalink](#jsonrpcnotification-jsonrpc)&#x20;

### `JSONRPCRequest`

interface JSONRPCRequest \{\
  [method](#jsonrpcrequest-method): string;\
  [params](#jsonrpcrequest-params)?: \{ \[key: string]: any };\
  [jsonrpc](#jsonrpcrequest-jsonrpc): "2.0";\
  [id](#jsonrpcrequest-id): [RequestId](#requestid);\
}A request that expects a response.  method: string[Permalink](#jsonrpcrequest-method)  Inherited from Request.method params?: \{ \[key: string]: any }[Permalink](#jsonrpcrequest-params)  Inherited from Request.params jsonrpc: "2.0"[Permalink](#jsonrpcrequest-jsonrpc)  id: RequestId[Permalink](#jsonrpcrequest-id)&#x20;

### `JSONRPCResponse`

JSONRPCResponse: [JSONRPCResultResponse](#jsonrpcresultresponse) | [JSONRPCErrorResponse](#jsonrpcerrorresponse)

A response to a request, containing either the result or an error.

### `JSONRPCResultResponse`

interface JSONRPCResultResponse \{\
  [jsonrpc](#jsonrpcresultresponse-jsonrpc): "2.0";\
  [id](#jsonrpcresultresponse-id): [RequestId](#requestid);\
  [result](#jsonrpcresultresponse-result): [Result](#result);\
}

A successful (non-error) response to a request.

- `jsonrpc: "2.0"`
- `id: RequestId`
- `result: Result`

## Common Types

### `Annotations`

interface Annotations \{\
  [audience](#annotations-audience)?: [Role](#role)\[];\
  [priority](#annotations-priority)?: number;\
  [lastModified](#annotations-lastmodified)?: string;\
}Optional annotations for the client. The client can use annotations to inform how objects are used or displayed  audience?: Role\[][Permalink](#annotations-audience) Describes who the intended audience of this object or data is. It can include multiple entries to indicate content useful for multiple audiences (e.g., `["user", "assistant"]`).  priority?: number[Permalink](#annotations-priority) Describes how important this data is for operating the server. A value of 1 means "most important," and indicates that the data is
effectively required, while 0 means "least important," and indicates that
the data is entirely optional.  lastModified?: string[Permalink](#annotations-lastmodified) The moment the resource was last modified, as an ISO 8601 formatted string. Should be an ISO 8601 formatted string (e.g., "2025-01-12T15:00:58Z"). Examples: last activity timestamp in an open file, timestamp when the resource
was attached, etc.&#x20;
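
One way a client might use these fields is to filter items by audience and order them by priority. In this sketch, `Annotated`, `selectFor`, the default priority of 0.5, and treating a missing `audience` as "everyone" are all assumptions; the schema does not define defaults for these fields.

```typescript
type Role = "user" | "assistant";

interface Annotations {
  audience?: Role[];
  priority?: number;
  lastModified?: string;
}

// Hypothetical wrapper for any object that can carry annotations.
interface Annotated {
  label: string;
  annotations?: Annotations;
}

// Assumption: items without a priority sit in the middle of the 0..1 range.
const DEFAULT_PRIORITY = 0.5;

// Hypothetical helper: keeps items meant for `role`, most important first.
function selectFor(role: Role, items: Annotated[]): Annotated[] {
  const priorityOf = (item: Annotated): number =>
    item.annotations?.priority ?? DEFAULT_PRIORITY;
  return items
    // Assumption: no `audience` means the item suits every role.
    .filter((item) => item.annotations?.audience?.includes(role) ?? true)
    .sort((a, b) => priorityOf(b) - priorityOf(a));
}
```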

### `Cursor`

Cursor: string

An opaque token used to represent a cursor for pagination.

### `EmptyResult`

EmptyResult: [Result](#result)

A result that indicates success but carries no data.

### `Icon`

interface Icon \{\
  [src](#icon-src): string;\
  [mimeType](#icon-mimetype)?: string;\
  [sizes](#icon-sizes)?: string\[];\
  [theme](#icon-theme)?: "light" | "dark";\
}An optionally-sized icon that can be displayed in a user interface.  src: string[Permalink](#icon-src) A standard URI pointing to an icon resource. May be an HTTP/HTTPS URL or a `data:` URI with Base64-encoded image data. Consumers SHOULD take steps to ensure URLs serving icons are from the
same domain as the client/server or a trusted domain. Consumers SHOULD take appropriate precautions when consuming SVGs as they can contain
executable JavaScript.  mimeType?: string[Permalink](#icon-mimetype) Optional MIME type override if the source MIME type is missing or generic.
For example: `"image/png"`, `"image/jpeg"`, or `"image/svg+xml"`.  sizes?: string\[][Permalink](#icon-sizes) Optional array of strings that specify sizes at which the icon can be used.
Each string should be in WxH format (e.g., `"48x48"`, `"96x96"`) or `"any"` for scalable formats like SVG. If not provided, the client should assume that the icon can be used at any size.  theme?: "light" | "dark"[Permalink](#icon-theme) Optional specifier for the theme this icon is designed for. `"light"` indicates
the icon is designed to be used with a light background, and `"dark"` indicates
the icon is designed to be used with a dark background. If not provided, the client should assume the icon can be used with any theme.&#x20;
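
The `src`, `sizes`, and `theme` rules can be combined into a simple selection routine. This is a sketch under stated assumptions: `pickIcon`, `isTrustedSrc`, and the `trustedHosts` allow-list are hypothetical, and it takes the first match rather than ranking candidates.

```typescript
interface Icon {
  src: string;
  mimeType?: string;
  sizes?: string[];
  theme?: "light" | "dark";
}

// Hypothetical check: accepts `data:` URIs and HTTP(S) URLs on an allow-list.
function isTrustedSrc(src: string, trustedHosts: string[]): boolean {
  let url: URL;
  try {
    url = new URL(src);
  } catch {
    return false; // not a parseable URI
  }
  if (url.protocol === "data:") return true;
  const isHttp = url.protocol === "https:" || url.protocol === "http:";
  return isHttp && trustedHosts.includes(url.hostname);
}

// Hypothetical helper: returns the first icon usable at `size` on `theme`.
function pickIcon(
  icons: Icon[],
  size: string,
  theme: "light" | "dark",
  trustedHosts: string[],
): Icon | undefined {
  return icons.find(
    (icon) =>
      isTrustedSrc(icon.src, trustedHosts) &&
      // A missing `theme` or `sizes` means "usable with any".
      (icon.theme === undefined || icon.theme === theme) &&
      (icon.sizes === undefined || icon.sizes.includes(size) || icon.sizes.includes("any")),
  );
}
```

The origin check does not inspect content, so SVG icons (including those in `data:` URIs) would still need separate precautions.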

### `InputResponseRequestParams`

interface InputResponseRequestParams \{\
  [\_meta](#inputresponserequestparams-_meta): [RequestMetaObject](#requestmetaobject);\
  [inputResponses](#inputresponserequestparams-inputresponses)?: [InputResponses](#inputresponses);\
  [requestState](#inputresponserequestparams-requeststate)?: string;\
}Common params for any request.  \_meta: RequestMetaObject[Permalink](#inputresponserequestparams-_meta)  Inherited from [RequestParams](#requestparams).[\_meta](#requestparams-_meta) inputResponses?: InputResponses[Permalink](#inputresponserequestparams-inputresponses)  requestState?: string[Permalink](#inputresponserequestparams-requeststate)&#x20;

### `JSONArray`

JSONArray: [JSONValue](#jsonvalue)\[]

### `JSONObject`

JSONObject: \{ \[key: string]: [JSONValue](#jsonvalue) }

Type declaration:

- \[key: string]: [JSONValue](#jsonvalue)

### `JSONValue`

JSONValue: string | number | boolean | null | [JSONObject](#jsonobject) | [JSONArray](#jsonarray)

### `LoggingLevel`

LoggingLevel:\
  | "debug"\
  | "info"\
  | "notice"\
  | "warning"\
  | "error"\
  | "critical"\
  | "alert"\
  | "emergency"

The severity of a log message. These map to syslog message severities, as specified in [RFC 5424, section 6.2.1](https://datatracker.ietf.org/doc/html/rfc5424#section-6.2.1).

**Deprecated** as of protocol version 2026-07-28 (SEP-2577). Remains in the specification for at least twelve months; see the deprecated features registry.

### `MetaObject`

MetaObject: Record\<string, unknown>

Represents the contents of a `_meta` field, which clients and servers use to attach additional metadata to their interactions.

Certain key names are reserved by MCP for protocol-level metadata; implementations MUST NOT make assumptions about values at these keys. Additionally, specific schema definitions may reserve particular names for purpose-specific metadata, as declared in those definitions.

Valid keys have two segments:

**Prefix:**

- Optional. If specified, MUST be a series of *labels* separated by dots (`.`), followed by a slash (`/`).
- Labels MUST start with a letter and end with a letter or digit. Interior characters may be letters, digits, or hyphens (`-`).
- Implementations SHOULD use reverse DNS notation (e.g., `com.example/` rather than `example.com/`).
- Any prefix where the second label is `modelcontextprotocol` or `mcp` is **reserved** for MCP use. For example: `io.modelcontextprotocol/`, `dev.mcp/`, `org.modelcontextprotocol.api/`, and `com.mcp.tools/` are all reserved. However, `com.example.mcp/` is NOT reserved, as the second label is `example`.

**Name:**

- Unless empty, MUST start and end with an alphanumeric character (`[a-z0-9A-Z]`).
- Interior characters may be alphanumeric, hyphens (`-`), underscores (`_`), or dots (`.`).

See [General fields: `_meta`](/specification/2026-07-28/basic/index#_meta) for more details.
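
The prefix and name rules translate fairly directly into two regular expressions. The sketch assumes that "letter" means ASCII letters and that the reserved-label comparison is case-sensitive; the function names are hypothetical.

```typescript
// Label: starts with a letter, ends with a letter or digit (assumes ASCII letters).
const LABEL = /^[A-Za-z](?:[A-Za-z0-9-]*[A-Za-z0-9])?$/;
// Name: empty, or alphanumeric at both ends with `-`, `_`, `.` allowed inside.
const KEY_NAME = /^(?:[A-Za-z0-9](?:[A-Za-z0-9._-]*[A-Za-z0-9])?)?$/;

// Hypothetical helper: splits a key at the first slash into labels and name.
function splitKey(key: string): { labels: string[]; keyName: string } {
  const slash = key.indexOf("/");
  if (slash === -1) return { labels: [], keyName: key };
  return { labels: key.slice(0, slash).split("."), keyName: key.slice(slash + 1) };
}

// Hypothetical helper: true when both segments follow the naming rules.
function isValidMetaKey(key: string): boolean {
  const { labels, keyName } = splitKey(key);
  return labels.every((label) => LABEL.test(label)) && KEY_NAME.test(keyName);
}

// Hypothetical helper: only the second label decides reservation (case-sensitive by assumption).
function isReservedMetaKey(key: string): boolean {
  const second = splitKey(key).labels[1];
  return second === "modelcontextprotocol" || second === "mcp";
}
```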

### `NotificationMetaObject`

interface NotificationMetaObject \{\
  ["io.modelcontextprotocol/subscriptionId"](#notificationmetaobject-iomodelcontextprotocolsubscriptionid)?: [RequestId](#requestid);\
  \[key: string]: unknown;\
}Extends [MetaObject](#metaobject) with additional notification-specific fields. All key naming rules from `MetaObject` apply.   See<ul> <li>[MetaObject](#metaobject) for key naming rules and reserved prefixes.</li> <li>[General fields: `_meta`](/specification/2026-07-28/basic/index#_meta) for more details.</li> </ul>  "io.modelcontextprotocol/subscriptionId"?: RequestId[Permalink](#notificationmetaobject-iomodelcontextprotocolsubscriptionid) Identifies the subscription stream a notification was delivered on. The
server MUST include this key on every notification delivered via a [subscriptions/listen](#subscriptionslistenrequest) stream, so the
client can correlate the notification with the originating subscription.
The key is absent on notifications not delivered via a subscription
stream (e.g. progress notifications for an in-flight request), which is
why it is optional here. The value is the JSON-RPC ID of the `subscriptions/listen` request that
opened the stream.&#x20;
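
Because the value is the ID of the `subscriptions/listen` request, a client could key its handlers by that ID. In this minimal sketch, `routeNotification`, the handler map, and sending unknown subscription IDs to a fallback handler are assumptions rather than protocol requirements.

```typescript
type RequestId = string | number;

// Hypothetical, reduced view of an incoming notification.
interface IncomingNotification {
  method: string;
  params?: { _meta?: Record<string, unknown> };
}

type Handler = (notification: IncomingNotification) => void;

const SUBSCRIPTION_ID = "io.modelcontextprotocol/subscriptionId";

// Hypothetical helper: `subscriptions` is keyed by the ID of each
// `subscriptions/listen` request the client has sent.
function routeNotification(
  notification: IncomingNotification,
  subscriptions: Map<RequestId, Handler>,
  fallback: Handler,
): void {
  const id = notification.params?._meta?.[SUBSCRIPTION_ID];
  const handler =
    typeof id === "string" || typeof id === "number" ? subscriptions.get(id) : undefined;
  // Assumption: absent or unknown IDs go to the fallback handler.
  (handler ?? fallback)(notification);
}
```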

### `NotificationParams`

interface NotificationParams \{\
  [\_meta](#notificationparams-_meta)?: [NotificationMetaObject](#notificationmetaobject);\
}Common params for any notification.  \_meta?: NotificationMetaObject[Permalink](#notificationparams-_meta)&#x20;

### `PaginatedRequestParams`

interface PaginatedRequestParams \{\
  [\_meta](#paginatedrequestparams-_meta): [RequestMetaObject](#requestmetaobject);\
  [cursor](#paginatedrequestparams-cursor)?: string;\
}Common params for paginated requests.  <details> <summary>Example: List request with cursor[Permalink](#paginatedrequestparams-example-list-request-with-cursor)</summary><pre>`{  "_meta": {    "io.modelcontextprotocol/protocolVersion": "2026-07-28",    "io.modelcontextprotocol/clientInfo": {      "name": "ExampleClient",      "version": "1.0.0"    },    "io.modelcontextprotocol/clientCapabilities": {}  },  "cursor": "eyJwYWdlIjogMn0="} `Copy</pre> </details> \_meta: RequestMetaObject[Permalink](#paginatedrequestparams-_meta)  Inherited from [RequestParams](#requestparams).[\_meta](#requestparams-_meta) cursor?: string[Permalink](#paginatedrequestparams-cursor) An opaque token representing the current pagination position.
If provided, the server should return results starting after this cursor.&#x20;
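
A client typically walks a paginated list by echoing each cursor back unchanged. The sketch assumes that each page reports the next position in a `nextCursor` field that is absent on the last page; `Page`, `items`, `fetchPage`, and `collectAll` are hypothetical, and the call is synchronous only to keep the loop short.

```typescript
// Hypothetical page shape; `items` and `nextCursor` are assumed field names.
interface Page<T> {
  items: T[];
  nextCursor?: string;
}

// Hypothetical helper: `fetchPage` is assumed to attach the required `_meta`
// and to send `cursor` only when it is defined.
function collectAll<T>(fetchPage: (cursor?: string) => Page<T>): T[] {
  const all: T[] = [];
  let cursor: string | undefined;
  do {
    const page: Page<T> = fetchPage(cursor);
    all.push(...page.items);
    // The cursor is opaque: it is passed back without being parsed or altered.
    cursor = page.nextCursor;
  } while (cursor !== undefined);
  return all;
}
```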

### `ProgressToken`

ProgressToken: string | number

A progress token, used to associate progress notifications with the original request.

### `RequestId`

RequestId: string | number

An ID that uniquely identifies a request in JSON-RPC.

### `RequestMetaObject`

interface RequestMetaObject \{\
  [progressToken](#requestmetaobject-progresstoken)?: [ProgressToken](#progresstoken);\
  ["io.modelcontextprotocol/protocolVersion"](#requestmetaobject-iomodelcontextprotocolprotocolversion): string;\
  ["io.modelcontextprotocol/clientInfo"](#requestmetaobject-iomodelcontextprotocolclientinfo)?: [Implementation](#implementation);\
  ["io.modelcontextprotocol/clientCapabilities"](#requestmetaobject-iomodelcontextprotocolclientcapabilities): [ClientCapabilities](#clientcapabilities);\
  ["io.modelcontextprotocol/logLevel"](#requestmetaobject-iomodelcontextprotocolloglevel)?: [LoggingLevel](#logginglevel);\
  \[key: string]: unknown;\
}Extends [MetaObject](#metaobject) with additional request-specific fields. All key naming rules from `MetaObject` apply.   See<ul> <li>[MetaObject](#metaobject) for key naming rules and reserved prefixes.</li> <li>[General fields: `_meta`](/specification/2026-07-28/basic/index#_meta) for more details.</li> </ul>  progressToken?: ProgressToken[Permalink](#requestmetaobject-progresstoken) If specified, the caller is requesting out-of-band progress notifications for this request (as represented by [notifications/progress](#progressnotification)). The value of this parameter is an opaque token that will be attached to any subsequent notifications. The receiver is not obligated to provide these notifications.  "io.modelcontextprotocol/protocolVersion": string[Permalink](#requestmetaobject-iomodelcontextprotocolprotocolversion) The MCP Protocol Version being used for this request. Required. For the HTTP transport, this value MUST match the `MCP-Protocol-Version`
header; otherwise the server MUST return a `400 Bad Request`. If the
server does not support the requested version, it MUST return an [UnsupportedProtocolVersionError](#unsupportedprotocolversionerror).  "io.modelcontextprotocol/clientInfo"?: Implementation[Permalink](#requestmetaobject-iomodelcontextprotocolclientinfo) Identifies the client software making the request. Clients SHOULD
include this field on every request unless specifically configured not
to do so. The [Implementation](#implementation) schema requires `name` and `version`; other
fields are optional. The value is self-reported by the client and is not verified by the
protocol. It is intended for display, logging, and debugging. Servers
SHOULD NOT use it to change their behavior, and SHOULD NOT rely on it for
security decisions.  "io.modelcontextprotocol/clientCapabilities": ClientCapabilities[Permalink](#requestmetaobject-iomodelcontextprotocolclientcapabilities) The client's capabilities for this specific request. Required. Capabilities are declared per-request rather than once at initialization;
an empty object means the client supports no optional capabilities.
Servers MUST NOT infer capabilities from prior requests.  "io.modelcontextprotocol/logLevel"?: LoggingLevel[Permalink](#requestmetaobject-iomodelcontextprotocolloglevel) The desired log level for this request. Optional. If absent, the server MUST NOT send any [notifications/message](#loggingmessagenotification)
notifications for this request. The client opts in to log messages by
explicitly setting a level. Replaces the former `logging/setLevel` RPC.    DeprecatedDeprecated as of protocol version 2026-07-28 (SEP-2577).
Remains in the specification for at least twelve months; see the
deprecated features registry.&#x20;
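
A rough sketch of both sides: the client builds this object for every request, and the server consults the log level before emitting a message. `buildMeta` and `shouldSendLog` are hypothetical, the types are simplified, and reading the level as "this severity or higher" is an assumption.

```typescript
// Ordered from least to most severe.
const LEVELS = [
  "debug", "info", "notice", "warning", "error", "critical", "alert", "emergency",
] as const;
type LoggingLevel = (typeof LEVELS)[number];

// Simplified: Implementation and ClientCapabilities are reduced to minimal shapes.
interface RequestMetaObject {
  "io.modelcontextprotocol/protocolVersion": string;
  "io.modelcontextprotocol/clientInfo"?: { name: string; version: string };
  "io.modelcontextprotocol/clientCapabilities": Record<string, unknown>;
  "io.modelcontextprotocol/logLevel"?: LoggingLevel;
  [key: string]: unknown;
}

// Hypothetical client helper: capabilities are restated on each request.
function buildMeta(logLevel?: LoggingLevel): RequestMetaObject {
  const meta: RequestMetaObject = {
    "io.modelcontextprotocol/protocolVersion": "2026-07-28",
    "io.modelcontextprotocol/clientInfo": { name: "ExampleClient", version: "1.0.0" },
    "io.modelcontextprotocol/clientCapabilities": {},
  };
  if (logLevel !== undefined) meta["io.modelcontextprotocol/logLevel"] = logLevel;
  return meta;
}

// Hypothetical server helper: decides whether a log message may be sent.
function shouldSendLog(meta: RequestMetaObject, level: LoggingLevel): boolean {
  const requested = meta["io.modelcontextprotocol/logLevel"];
  if (requested === undefined) return false; // the client did not opt in
  // Assumption: the requested level acts as a minimum severity.
  return LEVELS.indexOf(level) >= LEVELS.indexOf(requested);
}
```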

### `RequestParams`

interface RequestParams \{\
  [\_meta](#requestparams-_meta): [RequestMetaObject](#requestmetaobject);\
}Common params for any request.  \_meta: RequestMetaObject[Permalink](#requestparams-_meta)&#x20;

### `Result`

interface Result \{\
  [\_meta](#result-_meta)?: [ResultMetaObject](#resultmetaobject);\
  [resultType](#result-resulttype): string;\
  \[key: string]: unknown;\
}Common result fields.  \_meta?: ResultMetaObject[Permalink](#result-_meta)  resultType: string[Permalink](#result-resulttype) Indicates the type of the result, which allows the client to determine
how to parse the result object. Servers implementing this protocol version MUST include this field.
For backward compatibility, when a client receives a result from a
server implementing an earlier protocol version (which does not include `resultType`), the client MUST treat the absent field as `"complete"`.&#x20;

### `ResultMetaObject`

interface ResultMetaObject \{\
  ["io.modelcontextprotocol/serverInfo"](#resultmetaobject-iomodelcontextprotocolserverinfo)?: [Implementation](#implementation);\
  \[key: string]: unknown;\
}Extends [MetaObject](#metaobject) with additional result-specific fields. All key naming rules from `MetaObject` apply.   See<ul> <li>[MetaObject](#metaobject) for key naming rules and reserved prefixes.</li> <li>[General fields: `_meta`](/specification/2026-07-28/basic/index#_meta) for more details.</li> </ul>  "io.modelcontextprotocol/serverInfo"?: Implementation[Permalink](#resultmetaobject-iomodelcontextprotocolserverinfo) Identifies the server software producing the response. Servers SHOULD
include this field on every response unless specifically configured not
to do so. The [Implementation](#implementation) schema requires `name` and `version`; other
fields are optional. The value is self-reported by the server and is not verified by the
protocol. It is intended for display, logging, and debugging. Clients
SHOULD NOT use it to change their behavior, and SHOULD NOT rely on it for
security decisions.&#x20;

### `ResultType`

ResultType: "complete" | "input_required" | string

Indicates the type of a [Result](#result) object, allowing the client to determine how to parse the response.

- `complete`: The request completed successfully and the result contains the final content.
- `input_required`: The request requires additional input, and the result contains an [InputRequiredResult](#inputrequiredresult) object with instructions for the client to provide that input before retrying the original request.
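
A client might branch on this value as sketched here, applying the rule from `Result` that an absent `resultType` means `"complete"`. `nextStep` and its return labels are hypothetical; the type also admits any other string, and the sketch treats a value it does not recognize as invalid, as the specification requires.

```typescript
// `resultType` is optional here only because older servers omit it.
interface IncomingResult {
  resultType?: string;
  [key: string]: unknown;
}

// Hypothetical labels for what the client does next.
type NextStep = "use-content" | "gather-input-and-retry" | "invalid";

// Hypothetical helper: maps a result to the client's next action.
function nextStep(result: IncomingResult): NextStep {
  switch (result.resultType ?? "complete") {
    case "complete":
      return "use-content";
    case "input_required":
      return "gather-input-and-retry";
    default:
      // A value the client does not recognize MUST be considered invalid.
      return "invalid";
  }
}
```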

### `Role`

Role: "user" | "assistant"

The sender or recipient of messages and data in a conversation.

## Errors

### `Error`

interface Error \{\
  [code](#error-code): number;\
  [message](#error-message): string;\
  [data](#error-data)?: unknown;\
} code: number[Permalink](#error-code) The error type that occurred.  message: string[Permalink](#error-message) A short description of the error. The message SHOULD be limited to a concise single sentence.  data?: unknown[Permalink](#error-data) Additional information about the error. The value of this member is defined by the sender (e.g. detailed error information, nested errors etc.).&#x20;

### `HEADER_MISMATCH`

HEADER_MISMATCH: -32020

Error code returned when the HTTP headers of a request do not match the corresponding values in the request body, or when required headers are missing or malformed.

### `HeaderMismatchError`

interface HeaderMismatchError \{\
  [jsonrpc](#headermismatcherror-jsonrpc): "2.0";\
  [id](#headermismatcherror-id)?: [RequestId](#requestid);\
  [error](#headermismatcherror-error): [Error](#error) & \{ code: -32020 };\
}Returned when a server rejects a request because the values in the HTTP
headers do not match the corresponding values in the request body, or
because required headers are missing or malformed. For HTTP, the response
status code MUST be `400 Bad Request`.  <details> <summary>Example: Header mismatch[Permalink](#headermismatcherror-example-header-mismatch)</summary><pre>`{  "jsonrpc": "2.0",  "id": 1,  "error": {    "code": -32020,    "message": "Header mismatch: Mcp-Name header value 'foo' does not match body value 'bar'"  }} `Copy</pre> </details> jsonrpc: "2.0"[Permalink](#headermismatcherror-jsonrpc)  Inherited from [JSONRPCErrorResponse](#jsonrpcerrorresponse).[jsonrpc](#jsonrpcerrorresponse-jsonrpc) id?: RequestId[Permalink](#headermismatcherror-id)  Inherited from [JSONRPCErrorResponse](#jsonrpcerrorresponse).[id](#jsonrpcerrorresponse-id) error: Error & \{ code: -32020 }[Permalink](#headermismatcherror-error)&#x20;
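
As an illustration, a server could compare the `MCP-Protocol-Version` header with the version in the request's `_meta`. This sketch covers only that one header; `checkVersionHeader`, the `Rejection` shape, the message wording, and the lowercase header keys are assumptions.

```typescript
type RequestId = string | number;

// Hypothetical pairing of an HTTP status code and a JSON-RPC error body.
interface Rejection {
  httpStatus: number;
  body: { jsonrpc: "2.0"; id?: RequestId; error: { code: number; message: string } };
}

// Hypothetical helper: returns a rejection, or undefined when the values agree.
// Assumption: header names have already been lowercased by the HTTP layer.
function checkVersionHeader(
  id: RequestId,
  headers: Record<string, string | undefined>,
  bodyVersion: string,
): Rejection | undefined {
  const headerVersion = headers["mcp-protocol-version"];
  if (headerVersion === bodyVersion) return undefined;
  const message =
    headerVersion === undefined
      ? "Header mismatch: MCP-Protocol-Version header is missing"
      : `Header mismatch: MCP-Protocol-Version header value '${headerVersion}' does not match body value '${bodyVersion}'`;
  return { httpStatus: 400, body: { jsonrpc: "2.0", id, error: { code: -32020, message } } };
}
```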

### `InternalError`

interface InternalError \{\
  [message](#internalerror-message): string;\
  [data](#internalerror-data)?: unknown;\
  [code](#internalerror-code): -32603;\
}A JSON-RPC error indicating that an internal error occurred on the receiver. This error is returned when the receiver encounters an unexpected condition that prevents it from fulfilling the request.   See[JSON-RPC 2.0 Error Object](https://www.jsonrpc.org/specification#error_object)  <details> <summary>Example: Unexpected error[Permalink](#internalerror-example-unexpected-error)</summary><pre>`{  "code": -32603,  "message": "Internal error"} `Copy</pre> </details> message: string[Permalink](#internalerror-message) A short description of the error. The message SHOULD be limited to a concise single sentence.  Inherited from [Error](#error).[message](#error-message) data?: unknown[Permalink](#internalerror-data) Additional information about the error. The value of this member is defined by the sender (e.g. detailed error information, nested errors etc.).  Inherited from [Error](#error).[data](#error-data) code: -32603[Permalink](#internalerror-code) The error type that occurred.  Overrides [Error](#error).[code](#error-code)

### `InvalidParamsError`

interface InvalidParamsError \{\
  [message](#invalidparamserror-message): string;\
  [data](#invalidparamserror-data)?: unknown;\
  [code](#invalidparamserror-code): -32602;\
}A JSON-RPC error indicating that the method parameters are invalid or malformed. In MCP, this error is returned in various contexts when request parameters fail validation: <ul> <li>**Tools**: Unknown tool name, or a request that does not satisfy the `CallToolRequest` schema. Invalid tool arguments are instead reported as tool execution errors, with `isError` set to true</li> <li>**Prompts**: Unknown prompt name or missing required arguments</li> <li>**Pagination**: Invalid or expired cursor values</li> <li>**Logging** (deprecated): Invalid log level</li> <li>**Sampling** (deprecated): Missing tool result or tool results mixed with other content</li> </ul>   See[JSON-RPC 2.0 Error Object](https://www.jsonrpc.org/specification#error_object)  <details> <summary>Example: Unknown tool[Permalink](#invalidparamserror-example-unknown-tool)</summary><pre>`{  "code": -32602,  "message": "Unknown tool: invalid_tool_name"} `Copy</pre> </details> <details> <summary>Example: Malformed tool call[Permalink](#invalidparamserror-example-malformed-tool-call)</summary><pre>`{  "code": -32602,  "message": "Invalid params for tools/call: 'arguments' must be an object"} `Copy</pre> </details> <details> <summary>Example: Unknown prompt[Permalink](#invalidparamserror-example-unknown-prompt)</summary><pre>`{  "code": -32602,  "message": "Unknown prompt: invalid_prompt_name"} `Copy</pre> </details> <details> <summary>Example: Invalid cursor[Permalink](#invalidparamserror-example-invalid-cursor)</summary><pre>`{  "code": -32602,  "message": "Invalid cursor"} `Copy</pre> </details> message: string[Permalink](#invalidparamserror-message) A short description of the error. The message SHOULD be limited to a concise single sentence.  Inherited from [Error](#error).[message](#error-message) data?: unknown[Permalink](#invalidparamserror-data) Additional information about the error. The value of this member is defined by the sender (e.g. detailed error information, nested errors etc.).  
Inherited from [Error](#error).[data](#error-data) code: -32602[Permalink](#invalidparamserror-code) The error type that occurred.  Overrides [Error](#error).[code](#error-code)
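
For tools, the distinction is between a malformed or unknown call (`-32602`) and bad argument values (a result with `isError` set to true). A minimal sketch, assuming a single hypothetical tool named `double` with a numeric `value` argument and a simplified text-only result shape:

```typescript
// Simplified, assumed shapes for the two possible outcomes of a tool call.
type Outcome =
  | { error: { code: number; message: string } }
  | { result: { resultType: string; isError: boolean; content: { type: "text"; text: string }[] } };

// Hypothetical helper that wraps text in a completed tool result.
function toolResult(text: string, isError: boolean): Outcome {
  return { result: { resultType: "complete", isError, content: [{ type: "text", text }] } };
}

// Hypothetical handler for `tools/call` exposing one tool, `double`.
function callTool(toolName: string, args: unknown = {}): Outcome {
  if (typeof args !== "object" || args === null || Array.isArray(args)) {
    // The request itself is malformed: protocol-level error.
    const message = "Invalid params for tools/call: 'arguments' must be an object";
    return { error: { code: -32602, message } };
  }
  if (toolName !== "double") {
    return { error: { code: -32602, message: `Unknown tool: ${toolName}` } };
  }
  const value = (args as Record<string, unknown>).value;
  if (typeof value !== "number") {
    // Well-formed call with a bad argument: tool execution error.
    return toolResult("'value' must be a number", true);
  }
  return toolResult(String(value * 2), false);
}
```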

### `InvalidRequestError`

interface InvalidRequestError \{\
  [message](#invalidrequesterror-message): string;\
  [data](#invalidrequesterror-data)?: unknown;\
  [code](#invalidrequesterror-code): -32600;\
}A JSON-RPC error indicating that the request is not a valid request object. This error is returned when the message structure does not conform to the JSON-RPC 2.0 specification requirements for a request (e.g., missing required fields like `jsonrpc` or `method`, or using invalid types for these fields).   See[JSON-RPC 2.0 Error Object](https://www.jsonrpc.org/specification#error_object)  message: string[Permalink](#invalidrequesterror-message) A short description of the error. The message SHOULD be limited to a concise single sentence.  Inherited from [Error](#error).[message](#error-message) data?: unknown[Permalink](#invalidrequesterror-data) Additional information about the error. The value of this member is defined by the sender (e.g. detailed error information, nested errors etc.).  Inherited from [Error](#error).[data](#error-data) code: -32600[Permalink](#invalidrequesterror-code) The error type that occurred.  Overrides [Error](#error).[code](#error-code)

### `MethodNotFoundError`

interface MethodNotFoundError \{\
  [message](#methodnotfounderror-message): string;\
  [data](#methodnotfounderror-data)?: unknown;\
  [code](#methodnotfounderror-code): -32601;\
}A JSON-RPC error indicating that the requested method does not exist or is not available. In MCP, a server returns this error when a client invokes a method the server does not implement — either a genuinely unknown method, or one gated behind a server capability the server did not advertise (e.g., calling `prompts/list` when the `prompts` capability was not advertised). A request that requires a client capability the client did not declare is signalled instead by [MissingRequiredClientCapabilityError](#missingrequiredclientcapabilityerror) (`-32021`).   See[JSON-RPC 2.0 Error Object](https://www.jsonrpc.org/specification#error_object)  <details> <summary>Example: Prompts not supported[Permalink](#methodnotfounderror-example-prompts-not-supported)</summary><pre>`{  "code": -32601,  "message": "Prompts not supported",  "data": {    "reason": "Server does not support the prompts capability"  }} `Copy</pre> </details> message: string[Permalink](#methodnotfounderror-message) A short description of the error. The message SHOULD be limited to a concise single sentence.  Inherited from [Error](#error).[message](#error-message) data?: unknown[Permalink](#methodnotfounderror-data) Additional information about the error. The value of this member is defined by the sender (e.g. detailed error information, nested errors etc.).  Inherited from [Error](#error).[data](#error-data) code: -32601[Permalink](#methodnotfounderror-code) The error type that occurred.  Overrides [Error](#error).[code](#error-code)
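
Both cases share one code, so a server might handle them in a single gate before dispatch. In this sketch, `checkMethod`, the one-entry method table, and the message wording are assumptions.

```typescript
interface RpcError {
  code: number;
  message: string;
  data?: unknown;
}

// Hypothetical table: each known method and the server capability gating it.
const METHOD_CAPABILITY = new Map<string, string>([["prompts/list", "prompts"]]);

// Hypothetical helper: returns an error, or undefined when dispatch may proceed.
function checkMethod(method: string, advertised: Set<string>): RpcError | undefined {
  const capability = METHOD_CAPABILITY.get(method);
  if (capability === undefined) {
    // Genuinely unknown method.
    return { code: -32601, message: `Method not found: ${method}` };
  }
  if (!advertised.has(capability)) {
    // Known method, but its capability was not advertised by this server.
    const reason = `Server does not support the ${capability} capability`;
    return { code: -32601, message: `Method not available: ${method}`, data: { reason } };
  }
  return undefined;
}
```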

### `MISSING_REQUIRED_CLIENT_CAPABILITY`

MISSING_REQUIRED_CLIENT_CAPABILITY: -32021

Error code returned when a server requires a client capability that was not declared in the request's `clientCapabilities`.

### `MissingRequiredClientCapabilityError`

interface MissingRequiredClientCapabilityError \{\
  [jsonrpc](#missingrequiredclientcapabilityerror-jsonrpc): "2.0";\
  [id](#missingrequiredclientcapabilityerror-id)?: [RequestId](#requestid);\
  [error](#missingrequiredclientcapabilityerror-error): [Error](#error) & \{\
    code: -32021;\
    data: \{ requiredCapabilities: [ClientCapabilities](#clientcapabilities) };\
  };\
}Returned when processing a request requires a capability the client did not
declare in `clientCapabilities`. For HTTP, the response status code MUST be `400 Bad Request`.  <details> <summary>Example: Missing elicitation capability[Permalink](#missingrequiredclientcapabilityerror-example-missing-elicitation-capability)</summary><pre>`{  "jsonrpc": "2.0",  "id": 1,  "error": {    "code": -32021,    "message": "Server requires the elicitation capability for this request",    "data": {      "requiredCapabilities": {        "elicitation": {}      }    }  }} `Copy</pre> </details> jsonrpc: "2.0"[Permalink](#missingrequiredclientcapabilityerror-jsonrpc)  Inherited from [JSONRPCErrorResponse](#jsonrpcerrorresponse).[jsonrpc](#jsonrpcerrorresponse-jsonrpc) id?: RequestId[Permalink](#missingrequiredclientcapabilityerror-id)  Inherited from [JSONRPCErrorResponse](#jsonrpcerrorresponse).[id](#jsonrpcerrorresponse-id) error: Error & \{    code: -32021;    data: \{ requiredCapabilities: ClientCapabilities }; }[Permalink](#missingrequiredclientcapabilityerror-error)&#x20;
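
A server might build this error by comparing what a request needs with what the client declared on that same request. The sketch checks top-level capability names only; `checkClientCapabilities`, the message wording, and listing just the missing capabilities in `data` are assumptions.

```typescript
type RequestId = string | number;

interface MissingCapabilityResponse {
  jsonrpc: "2.0";
  id?: RequestId;
  error: {
    code: -32021;
    message: string;
    data: { requiredCapabilities: Record<string, object> };
  };
}

// Hypothetical helper: `declared` is this request's `clientCapabilities`.
function checkClientCapabilities(
  id: RequestId,
  declared: Record<string, unknown>,
  required: string[],
): MissingCapabilityResponse | undefined {
  const missing = required.filter((capability) => declared[capability] === undefined);
  if (missing.length === 0) return undefined;

  // Assumption: only the missing capabilities are reported, each as `{}`.
  const requiredCapabilities: Record<string, object> = {};
  for (const capability of missing) requiredCapabilities[capability] = {};

  const message = `Server requires the ${missing.join(", ")} capability for this request`;
  return { jsonrpc: "2.0", id, error: { code: -32021, message, data: { requiredCapabilities } } };
}
```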

### `ParseError`

interface ParseError \{\
  [message](#parseerror-message): string;\
  [data](#parseerror-data)?: unknown;\
  [code](#parseerror-code): -32700;\
}A JSON-RPC error indicating that invalid JSON was received by the server. This error is returned when the server cannot parse the JSON text of a message.   See[JSON-RPC 2.0 Error Object](https://www.jsonrpc.org/specification#error_object)  <details> <summary>Example: Invalid JSON[Permalink](#parseerror-example-invalid-json)</summary><pre>`{  "code": -32700,  "message": "Parse error: Invalid JSON"} `Copy</pre> </details> message: string[Permalink](#parseerror-message) A short description of the error. The message SHOULD be limited to a concise single sentence.  Inherited from [Error](#error).[message](#error-message) data?: unknown[Permalink](#parseerror-data) Additional information about the error. The value of this member is defined by the sender (e.g. detailed error information, nested errors etc.).  Inherited from [Error](#error).[data](#error-data) code: -32700[Permalink](#parseerror-code) The error type that occurred.  Overrides [Error](#error).[code](#error-code)
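
`ParseError` and `InvalidRequestError` correspond to two successive decoding stages: the text is not JSON at all, or it is JSON but not a valid request. A minimal sketch, assuming the input is expected to be a single request; `decodeRequest` and `Decoded` are hypothetical names.

```typescript
// Hypothetical outcome of decoding one incoming request.
type Decoded =
  | { ok: true; id: string | number; method: string }
  | { ok: false; error: { code: number; message: string } };

// Hypothetical helper: parses the text, then checks the request structure.
function decodeRequest(text: string): Decoded {
  let value: unknown;
  try {
    value = JSON.parse(text);
  } catch {
    // Stage 1: the text is not valid JSON.
    return { ok: false, error: { code: -32700, message: "Parse error: Invalid JSON" } };
  }

  // Stage 2: valid JSON that may still not be a request object.
  const invalid: Decoded = { ok: false, error: { code: -32600, message: "Invalid Request" } };
  if (typeof value !== "object" || value === null || Array.isArray(value)) return invalid;

  const { jsonrpc, id, method } = value as Record<string, unknown>;
  if (jsonrpc !== "2.0" || typeof method !== "string") return invalid;
  if (typeof id !== "string" && typeof id !== "number") return invalid;
  return { ok: true, id, method };
}
```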

### `UNSUPPORTED_PROTOCOL_VERSION`

UNSUPPORTED_PROTOCOL_VERSION: -32022

Error code returned when the request's protocol version is not supported by the server.

### `UnsupportedProtocolVersionError`

interface UnsupportedProtocolVersionError \{\
  [jsonrpc](#unsupportedprotocolversionerror-jsonrpc): "2.0";\
  [id](#unsupportedprotocolversionerror-id)?: [RequestId](#requestid);\
  [error](#unsupportedprotocolversionerror-error): [Error](#error) & \{\
    code: -32022;\
    data: \{ supported: string\[]; requested: string };\
  };\
}Returned when the request's protocol version is unknown to the server or
unsupported (e.g., a known experimental or draft version the server has
chosen not to implement). For HTTP, the response status code MUST be `400 Bad Request`.  <details> <summary>Example: Unsupported protocol version[Permalink](#unsupportedprotocolversionerror-example-unsupported-protocol-version)</summary><pre>`{  "jsonrpc": "2.0",  "id": 1,  "error": {    "code": -32022,    "message": "Unsupported protocol version",    "data": {      "supported": [        "2026-07-28",        "2025-11-25"      ],      "requested": "1900-01-01"    }  }} `Copy</pre> </details> jsonrpc: "2.0"[Permalink](#unsupportedprotocolversionerror-jsonrpc)  Inherited from [JSONRPCErrorResponse](#jsonrpcerrorresponse).[jsonrpc](#jsonrpcerrorresponse-jsonrpc) id?: RequestId[Permalink](#unsupportedprotocolversionerror-id)  Inherited from [JSONRPCErrorResponse](#jsonrpcerrorresponse).[id](#jsonrpcerrorresponse-id) error: Error & \{    code: -32022;    data: \{ supported: string\[]; requested: string }; }[Permalink](#unsupportedprotocolversionerror-error)&#x20;
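
The `supported` list gives a client enough information to choose a version to retry with. This is one possible policy, not one the schema mandates: `chooseRetryVersion` is hypothetical, and the client's list is assumed to be ordered from most to least preferred.

```typescript
interface UnsupportedVersionData {
  supported: string[];
  requested: string;
}

// Hypothetical helper: picks the client's most preferred version that the
// server also supports, or undefined when there is no overlap.
function chooseRetryVersion(
  clientVersions: string[], // assumption: ordered most preferred first
  data: UnsupportedVersionData,
): string | undefined {
  return clientVersions.find(
    // Skip the version that was just rejected to avoid repeating the failure.
    (version) => version !== data.requested && data.supported.includes(version),
  );
}
```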

## Content

### `AudioContent`

interface AudioContent \{\
  [type](#audiocontent-type): "audio";\
  [data](#audiocontent-data): string;\
  [mimeType](#audiocontent-mimetype): string;\
  [annotations](#audiocontent-annotations)?: [Annotations](#annotations);\
  [\_meta](#audiocontent-_meta)?: [MetaObject](#metaobject);\
}Audio provided to or from an LLM.  <details> <summary>Example: \`audio/wav\` content[Permalink](#audiocontent-example-audiowav-content)</summary><pre>`{  "type": "audio",  "data": "UklGRiQAAABXQVZFZm10IBAAAAABAAEARKwAAIhYAQACABAAZGF0YQAAAAA=",  "mimeType": "audio/wav"} `Copy</pre> </details> type: "audio"[Permalink](#audiocontent-type)  data: string[Permalink](#audiocontent-data) The base64-encoded audio data.  mimeType: string[Permalink](#audiocontent-mimetype) The MIME type of the audio. Different providers may support different audio types.  annotations?: Annotations[Permalink](#audiocontent-annotations) Optional annotations for the client.  \_meta?: MetaObject[Permalink](#audiocontent-_meta)&#x20;

### `BlobResourceContents`

interface BlobResourceContents \{\
  [uri](#blobresourcecontents-uri): string;\
  [mimeType](#blobresourcecontents-mimetype)?: string;\
  [\_meta](#blobresourcecontents-_meta)?: [MetaObject](#metaobject);\
  [blob](#blobresourcecontents-blob): string;\
} <details> <summary>Example: Image file contents[Permalink](#blobresourcecontents-example-image-file-contents)</summary><pre>`{  "uri": "file:///example.png",  "mimeType": "image/png",  "blob": "iVBORw0KGgoAAAANSUhEUgAAAAEAAAABCAYAAAAfFcSJAAAADUlEQVR42mNk+M9QDwADhgGAWjR9awAAAABJRU5ErkJggg=="} `Copy</pre> </details> uri: string[Permalink](#blobresourcecontents-uri) The URI of this resource.  Inherited from ResourceContents.uri mimeType?: string[Permalink](#blobresourcecontents-mimetype) The MIME type of this resource, if known.  Inherited from ResourceContents.mimeType \_meta?: MetaObject[Permalink](#blobresourcecontents-_meta)  Inherited from ResourceContents.\_meta blob: string[Permalink](#blobresourcecontents-blob) A base64-encoded string representing the binary data of the item.&#x20;

### `ContentBlock`

ContentBlock:\
  | [TextContent](#textcontent)\
  | [ImageContent](#imagecontent)\
  | [AudioContent](#audiocontent)\
  | [ResourceLink](#resourcelink)\
  | [EmbeddedResource](#embeddedresource)
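
Each member of this union carries a distinct `type` literal, so a client can dispatch on that field. The sketch below uses trimmed-down member types; `summarize` and its output format are hypothetical.

```typescript
// Trimmed member types: only the fields used below are kept.
type ContentBlock =
  | { type: "text"; text: string }
  | { type: "image"; data: string; mimeType: string }
  | { type: "audio"; data: string; mimeType: string }
  | { type: "resource_link"; uri: string; name: string }
  | { type: "resource"; resource: { uri: string } };

// Hypothetical helper: one-line summary of a content block.
function summarize(block: ContentBlock): string {
  switch (block.type) {
    case "text":
      return block.text;
    case "image":
    case "audio":
      return `[${block.type}: ${block.mimeType}]`;
    case "resource_link":
      return `[link: ${block.uri}]`;
    case "resource":
      return `[embedded: ${block.resource.uri}]`;
    default: {
      // Fails to compile if a union member is left unhandled.
      const unhandled: never = block;
      throw new Error(`Unknown content block: ${JSON.stringify(unhandled)}`);
    }
  }
}

console.log(summarize({ type: "image", data: "", mimeType: "image/png" })); // [image: image/png]
```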

### `EmbeddedResource`

interface EmbeddedResource \{\
  [type](#embeddedresource-type): "resource";\
  [resource](#embeddedresource-resource): [TextResourceContents](#textresourcecontents) | [BlobResourceContents](#blobresourcecontents);\
  [annotations](#embeddedresource-annotations)?: [Annotations](#annotations);\
  [\_meta](#embeddedresource-_meta)?: [MetaObject](#metaobject);\
}The contents of a resource, embedded into a prompt or tool call result. It is up to the client how best to render embedded resources for the benefit
of the LLM and/or the user.  <details> <summary>Example: Embedded file resource with annotations[Permalink](#embeddedresource-example-embedded-file-resource-with-annotations)</summary><pre>`{  "type": "resource",  "resource": {    "uri": "file:///project/src/main.rs",    "mimeType": "text/x-rust",    "text": "fn main() {\n    println!(\"Hello world!\");\n}"  },  "annotations": {    "audience": ["user", "assistant"],    "priority": 0.7,    "lastModified": "2025-05-03T14:30:00Z"  }} `Copy</pre> </details> type: "resource"[Permalink](#embeddedresource-type)  resource: TextResourceContents | BlobResourceContents[Permalink](#embeddedresource-resource)  annotations?: Annotations[Permalink](#embeddedresource-annotations) Optional annotations for the client.  \_meta?: MetaObject[Permalink](#embeddedresource-_meta)&#x20;
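
The two `resource` variants have no `type` tag, but one carries `text` and the other `blob`. One possible way to tell them apart when rendering is sketched below; `renderEmbedded` and its placeholder format are hypothetical, and a global `atob` is assumed.

```typescript
// Trimmed types: `annotations` and `_meta` are omitted.
interface EmbeddedResource {
  type: "resource";
  resource:
    | { uri: string; mimeType?: string; text: string }
    | { uri: string; mimeType?: string; blob: string };
}

// Hypothetical helper: show text inline and a placeholder for binary data.
function renderEmbedded(block: EmbeddedResource): string {
  const res = block.resource;
  if ("text" in res) return res.text;
  // atob returns one character per decoded byte.
  return `[binary ${res.mimeType ?? "unknown type"}, ${atob(res.blob).length} bytes]`;
}

console.log(
  renderEmbedded({
    type: "resource",
    resource: { uri: "file:///example.png", mimeType: "image/png", blob: "iVBORw0KGgo=" },
  }),
); // [binary image/png, 8 bytes]
```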

### `ImageContent`

interface ImageContent \{\
  [type](#imagecontent-type): "image";\
  [data](#imagecontent-data): string;\
  [mimeType](#imagecontent-mimetype): string;\
  [annotations](#imagecontent-annotations)?: [Annotations](#annotations);\
  [\_meta](#imagecontent-_meta)?: [MetaObject](#metaobject);\
}An image provided to or from an LLM.  <details> <summary>Example: \`image/png\` content with annotations[Permalink](#imagecontent-example-imagepng-content-with-annotations)</summary><pre>`{  "type": "image",  "data": "iVBORw0KGgoAAAANSUhEUgAAAAEAAAABCAYAAAAfFcSJAAAADUlEQVR42mNk+M9QDwADhgGAWjR9awAAAABJRU5ErkJggg==",  "mimeType": "image/png",  "annotations": {    "audience": ["user"],    "priority": 0.9  }} `Copy</pre> </details> type: "image"[Permalink](#imagecontent-type)  data: string[Permalink](#imagecontent-data) The base64-encoded image data.  mimeType: string[Permalink](#imagecontent-mimetype) The MIME type of the image. Different providers may support different image types.  annotations?: Annotations[Permalink](#imagecontent-annotations) Optional annotations for the client.  \_meta?: MetaObject[Permalink](#imagecontent-_meta)&#x20;

### `ResourceLink`

interface ResourceLink \{\
  [icons](#resourcelink-icons)?: [Icon](#icon)\[];\
  [name](#resourcelink-name): string;\
  [title](#resourcelink-title)?: string;\
  [uri](#resourcelink-uri): string;\
  [description](#resourcelink-description)?: string;\
  [mimeType](#resourcelink-mimetype)?: string;\
  [annotations](#resourcelink-annotations)?: [Annotations](#annotations);\
  [size](#resourcelink-size)?: number;\
  [\_meta](#resourcelink-_meta)?: [MetaObject](#metaobject);\
  [type](#resourcelink-type): "resource_link";\
}A resource that the server is capable of reading, included in a prompt or tool call result. Note: resource links returned by tools are not guaranteed to appear in the results of [resources/list](#listresourcesrequest) requests.  <details> <summary>Example: File resource link[Permalink](#resourcelink-example-file-resource-link)</summary><pre>`{  "type": "resource_link",  "uri": "file:///project/src/main.rs",  "name": "main.rs",  "description": "Primary application entry point",  "mimeType": "text/x-rust"} `Copy</pre> </details> icons?: Icon\[][Permalink](#resourcelink-icons) Optional set of sized icons that the client can display in a user interface. Clients that support rendering icons MUST support at least the following MIME types: <ul> <li>`image/png` - PNG images (safe, universal compatibility)</li> <li>`image/jpeg` (and `image/jpg`) - JPEG images (safe, universal compatibility)</li> </ul> Clients that support rendering icons SHOULD also support: <ul> <li>`image/svg+xml` - SVG images (scalable but requires security precautions)</li> <li>`image/webp` - WebP images (modern, efficient format)</li> </ul>  Inherited from [Resource](#resource).[icons](#resource-icons) name: string[Permalink](#resourcelink-name) Intended for programmatic or logical use, but used as a display name in past specs or fallback (if title isn't present).  Inherited from [Resource](#resource).[name](#resource-name) title?: string[Permalink](#resourcelink-title) Intended for UI and end-user contexts — optimized to be human-readable and easily understood,
even by those unfamiliar with domain-specific terminology. If not provided, the name should be used for display (except for [Tool](#tool),
where `annotations.title` should be given precedence over using `name`,
if present).  Inherited from [Resource](#resource).[title](#resource-title) uri: string[Permalink](#resourcelink-uri) The URI of this resource.  Inherited from [Resource](#resource).[uri](#resource-uri) description?: string[Permalink](#resourcelink-description) A description of what this resource represents. This can be used by clients to improve the LLM's understanding of available resources. It can be thought of like a "hint" to the model.  Inherited from [Resource](#resource).[description](#resource-description) mimeType?: string[Permalink](#resourcelink-mimetype) The MIME type of this resource, if known.  Inherited from [Resource](#resource).[mimeType](#resource-mimetype) annotations?: Annotations[Permalink](#resourcelink-annotations) Optional annotations for the client.  Inherited from [Resource](#resource).[annotations](#resource-annotations) size?: number[Permalink](#resourcelink-size) The size of the raw resource content, in bytes (i.e., before base64 encoding or any tokenization), if known. This can be used by Hosts to display file sizes and estimate context window usage.  Inherited from [Resource](#resource).[size](#resource-size) \_meta?: MetaObject[Permalink](#resourcelink-_meta)  Inherited from [Resource](#resource).[\_meta](#resource-_meta) type: "resource_link"[Permalink](#resourcelink-type)&#x20;
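
The display-name rules for `title` and `name` can be sketched as a fallback chain. The helpers `displayName` and `toolDisplayName` and the sample tool values are hypothetical.

```typescript
// Only the fields that affect the displayed label are modeled.
interface Named {
  name: string;
  title?: string;
}

interface ToolLike extends Named {
  annotations?: { title?: string };
}

// Hypothetical helper: prefer `title`, fall back to `name`.
function displayName(item: Named): string {
  return item.title ?? item.name;
}

// Hypothetical helper: for tools, `annotations.title` is tried before `name`.
function toolDisplayName(tool: ToolLike): string {
  return tool.title ?? tool.annotations?.title ?? tool.name;
}

console.log(displayName({ name: "main.rs" })); // main.rs
console.log(toolDisplayName({ name: "get_weather", annotations: { title: "Weather" } })); // Weather
```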

### `TextContent`

interface TextContent \{\
  [type](#textcontent-type): "text";\
  [text](#textcontent-text): string;\
  [annotations](#textcontent-annotations)?: [Annotations](#annotations);\
  [\_meta](#textcontent-_meta)?: [MetaObject](#metaobject);\
}Text provided to or from an LLM.  <details> <summary>Example: Text content[Permalink](#textcontent-example-text-content)</summary><pre>`{  "type": "text",  "text": "Tool result text"} `Copy</pre> </details> type: "text"[Permalink](#textcontent-type)  text: string[Permalink](#textcontent-text) The text content of the message.  annotations?: Annotations[Permalink](#textcontent-annotations) Optional annotations for the client.  \_meta?: MetaObject[Permalink](#textcontent-_meta)&#x20;

### `TextResourceContents`

interface TextResourceContents \{\
  [uri](#textresourcecontents-uri): string;\
  [mimeType](#textresourcecontents-mimetype)?: string;\
  [\_meta](#textresourcecontents-_meta)?: [MetaObject](#metaobject);\
  [text](#textresourcecontents-text): string;\
} <details> <summary>Example: Text file contents[Permalink](#textresourcecontents-example-text-file-contents)</summary><pre>`{  "uri": "file:///example.txt",  "mimeType": "text/plain",  "text": "Resource content"} `Copy</pre> </details> uri: string[Permalink](#textresourcecontents-uri) The URI of this resource.  Inherited from ResourceContents.uri mimeType?: string[Permalink](#textresourcecontents-mimetype) The MIME type of this resource, if known.  Inherited from ResourceContents.mimeType \_meta?: MetaObject[Permalink](#textresourcecontents-_meta)  Inherited from ResourceContents.\_meta text: string[Permalink](#textresourcecontents-text) The text of the item. This must only be set if the item can actually be represented as text (not binary data).&#x20;
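
A server needs some way to decide whether an item can be represented as text. The sketch below assumes a simple heuristic (valid UTF-8 with no NUL characters counts as text), which the schema does not prescribe; `toResourceContents` is a hypothetical helper.

```typescript
type ResourceContents = { uri: string; text: string } | { uri: string; blob: string };

// Hypothetical helper: choose the text or blob variant for raw bytes.
function toResourceContents(uri: string, bytes: Uint8Array): ResourceContents {
  try {
    // `fatal: true` makes decode() throw on invalid UTF-8.
    const decoded = new TextDecoder("utf-8", { fatal: true }).decode(bytes);
    // Assumption: a NUL character suggests binary data even when it decodes.
    if (decoded.indexOf("\0") === -1) return { uri, text: decoded };
  } catch {
    // Invalid UTF-8: fall through to the blob variant.
  }
  let binary = "";
  for (let i = 0; i < bytes.length; i++) binary += String.fromCharCode(bytes[i]);
  return { uri, blob: btoa(binary) };
}

console.log(toResourceContents("file:///example.txt", new TextEncoder().encode("Resource content")));
```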

## `completion/complete`

### `CompleteRequest`

interface CompleteRequest \{\
  [jsonrpc](#completerequest-jsonrpc): "2.0";\
  [id](#completerequest-id): [RequestId](#requestid);\
  [method](#completerequest-method): "completion/complete";\
  [params](#completerequest-params): [CompleteRequestParams](#completerequestparams);\
}A request from the client to the server, to ask for completion options.  <details> <summary>Example: Completion request[Permalink](#completerequest-example-completion-request)</summary><pre>`{  "jsonrpc": "2.0",  "id": "completion-example",  "method": "completion/complete",  "params": {    "_meta": {      "io.modelcontextprotocol/protocolVersion": "2026-07-28",      "io.modelcontextprotocol/clientInfo": {        "name": "ExampleClient",        "version": "1.0.0"      },      "io.modelcontextprotocol/clientCapabilities": {}    },    "ref": {      "type": "ref/prompt",      "name": "code_review"    },    "argument": {      "name": "language",      "value": "py"    }  }} `Copy</pre> </details> jsonrpc: "2.0"[Permalink](#completerequest-jsonrpc)  Inherited from [JSONRPCRequest](#jsonrpcrequest).[jsonrpc](#jsonrpcrequest-jsonrpc) id: RequestId[Permalink](#completerequest-id)  Inherited from [JSONRPCRequest](#jsonrpcrequest).[id](#jsonrpcrequest-id) method: "completion/complete"[Permalink](#completerequest-method)  Overrides [JSONRPCRequest](#jsonrpcrequest).[method](#jsonrpcrequest-method) params: CompleteRequestParams[Permalink](#completerequest-params)  Overrides [JSONRPCRequest](#jsonrpcrequest).[params](#jsonrpcrequest-params)

### `CompleteRequestParams`

interface CompleteRequestParams \{\
  [\_meta](#completerequestparams-_meta): [RequestMetaObject](#requestmetaobject);\
  [ref](#completerequestparams-ref): [PromptReference](#promptreference) | [ResourceTemplateReference](#resourcetemplatereference);\
  [argument](#completerequestparams-argument): \{ name: string; value: string };\
  [context](#completerequestparams-context)?: \{ arguments?: \{ \[key: string]: string } };\
}Parameters for a `completion/complete` request.  <details> <summary>Example: Prompt argument completion[Permalink](#completerequestparams-example-prompt-argument-completion)</summary><pre>`{  "_meta": {    "io.modelcontextprotocol/protocolVersion": "2026-07-28",    "io.modelcontextprotocol/clientInfo": {      "name": "ExampleClient",      "version": "1.0.0"    },    "io.modelcontextprotocol/clientCapabilities": {}  },  "ref": {    "type": "ref/prompt",    "name": "code_review"  },  "argument": {    "name": "language",    "value": "py"  }} `Copy</pre> </details> <details> <summary>Example: Prompt argument completion with context[Permalink](#completerequestparams-example-prompt-argument-completion-with-context)</summary><pre>`{  "_meta": {    "io.modelcontextprotocol/protocolVersion": "2026-07-28",    "io.modelcontextprotocol/clientInfo": {      "name": "ExampleClient",      "version": "1.0.0"    },    "io.modelcontextprotocol/clientCapabilities": {}  },  "ref": {    "type": "ref/prompt",    "name": "code_review"  },  "argument": {    "name": "framework",    "value": "fla"  },  "context": {    "arguments": {      "language": "python"    }  }} `Copy</pre> </details> \_meta: RequestMetaObject[Permalink](#completerequestparams-_meta)  Inherited from [RequestParams](#requestparams).[\_meta](#requestparams-_meta) ref: PromptReference | ResourceTemplateReference[Permalink](#completerequestparams-ref)  argument: \{ name: string; value: string }[Permalink](#completerequestparams-argument) The argument's information   Type Declaration <ul> <li> name: string The name of the argument </li> <li> value: string The value of the argument to use for completion matching. </li></ul> context?: \{ arguments?: \{ \[key: string]: string } }[Permalink](#completerequestparams-context) Additional, optional context for completions   Type Declaration <ul> <li> `Optional`arguments?: \{ \[key: string]: string } Previously-resolved variables in a URI template or prompt. </li></ul>
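
A client filling in prompt arguments one at a time might pass already-resolved values through `context.arguments`. In this sketch `buildPromptCompletion` is hypothetical, the `_meta` values are copied from the examples, and omitting an empty `context` is a choice rather than a requirement.

```typescript
// Trimmed to the prompt-reference case; `_meta` is loosely typed.
interface CompleteRequestParams {
  _meta: { [key: string]: unknown };
  ref: { type: "ref/prompt"; name: string };
  argument: { name: string; value: string };
  context?: { arguments?: { [key: string]: string } };
}

// Hypothetical helper: build params for completing one prompt argument.
function buildPromptCompletion(
  promptName: string,
  argName: string,
  partial: string,
  resolved: { [key: string]: string } = {},
): CompleteRequestParams {
  const params: CompleteRequestParams = {
    _meta: {
      "io.modelcontextprotocol/protocolVersion": "2026-07-28",
      "io.modelcontextprotocol/clientInfo": { name: "ExampleClient", version: "1.0.0" },
      "io.modelcontextprotocol/clientCapabilities": {},
    },
    ref: { type: "ref/prompt", name: promptName },
    argument: { name: argName, value: partial },
  };
  // Attach context only when earlier arguments have been resolved.
  if (Object.keys(resolved).length > 0) params.context = { arguments: resolved };
  return params;
}

console.log(buildPromptCompletion("code_review", "framework", "fla", { language: "python" }));
```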

### `CompleteResultResponse`

interface CompleteResultResponse \{\
  [jsonrpc](#completeresultresponse-jsonrpc): "2.0";\
  [id](#completeresultresponse-id): [RequestId](#requestid);\
  [result](#completeresultresponse-result): [CompleteResult](#completeresult);\
}A successful response from the server for a [completion/complete](#completerequest) request.  <details> <summary>Example: Completion result response[Permalink](#completeresultresponse-example-completion-result-response)</summary><pre>`{  "jsonrpc": "2.0",  "id": "completion-example",  "result": {    "resultType": "complete",    "completion": {      "values": ["flask"],      "total": 1,      "hasMore": false    }  }} `Copy</pre> </details> jsonrpc: "2.0"[Permalink](#completeresultresponse-jsonrpc)  Inherited from [JSONRPCResultResponse](#jsonrpcresultresponse).[jsonrpc](#jsonrpcresultresponse-jsonrpc) id: RequestId[Permalink](#completeresultresponse-id)  Inherited from [JSONRPCResultResponse](#jsonrpcresultresponse).[id](#jsonrpcresultresponse-id) result: CompleteResult[Permalink](#completeresultresponse-result)  Overrides [JSONRPCResultResponse](#jsonrpcresultresponse).[result](#jsonrpcresultresponse-result)

### `CompleteResult`

interface CompleteResult \{\
  [\_meta](#completeresult-_meta)?: [ResultMetaObject](#resultmetaobject);\
  [resultType](#completeresult-resulttype): string;\
  [completion](#completeresult-completion): \{ values: string\[]; total?: number; hasMore?: boolean };\
  \[key: string]: unknown;\
}The result returned by the server for a [completion/complete](#completerequest) request.  <details> <summary>Example: Single completion value[Permalink](#completeresult-example-single-completion-value)</summary><pre>`{  "resultType": "complete",  "completion": {    "values": ["flask"],    "total": 1,    "hasMore": false  }} `Copy</pre> </details> <details> <summary>Example: Multiple completion values with more available[Permalink](#completeresult-example-multiple-completion-values-with-more-available)</summary><pre>`{  "resultType": "complete",  "completion": {    "values": ["python", "pytorch", "pyside"],    "total": 10,    "hasMore": true  }} `Copy</pre> </details> \_meta?: ResultMetaObject[Permalink](#completeresult-_meta)  Inherited from [Result](#result).[\_meta](#result-_meta) resultType: string[Permalink](#completeresult-resulttype) Indicates the type of the result, which allows the client to determine
how to parse the result object. Servers implementing this protocol version MUST include this field.
For backward compatibility, when a client receives a result from a
server implementing an earlier protocol version (which does not include `resultType`), the client MUST treat the absent field as `"complete"`.  Inherited from [Result](#result).[resultType](#result-resulttype) completion: \{ values: string\[]; total?: number; hasMore?: boolean }[Permalink](#completeresult-completion)  Type Declaration <ul> <li> values: string\[] An array of completion values. Must not exceed 100 items. </li> <li> `Optional`total?: number The total number of completion options available. This can exceed the number of values actually sent in the response. </li> <li> `Optional`hasMore?: boolean Indicates whether there are additional completion options beyond those provided in the current response, even if the exact total is unknown. </li></ul>
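
The 100-item cap, the `total` and `hasMore` fields, and the `resultType` fallback can be sketched as follows. Prefix matching is an assumption (the schema does not fix a matching strategy), and both helpers are hypothetical.

```typescript
interface CompleteResult {
  resultType: string;
  completion: { values: string[]; total?: number; hasMore?: boolean };
}

const MAX_VALUES = 100; // `values` must not exceed 100 items.

// Hypothetical server-side helper. Assumption: prefix matching.
function buildCompleteResult(candidates: string[], prefix: string): CompleteResult {
  const matches = candidates.filter((c) => c.startsWith(prefix));
  const values = matches.slice(0, MAX_VALUES);
  return {
    resultType: "complete",
    completion: { values, total: matches.length, hasMore: matches.length > values.length },
  };
}

// Hypothetical client-side helper: an absent resultType means "complete".
function resultTypeOf(result: { resultType?: string }): string {
  return result.resultType ?? "complete";
}

console.log(buildCompleteResult(["flask", "fastapi", "django"], "fla").completion.values); // only "flask"
```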

### `PromptReference`

interface PromptReference \{\
  [name](#promptreference-name): string;\
  [title](#promptreference-title)?: string;\
  [type](#promptreference-type): "ref/prompt";\
}Identifies a prompt.  name: string[Permalink](#promptreference-name) Intended for programmatic or logical use, but used as a display name in past specs or fallback (if title isn't present).  Inherited from BaseMetadata.name title?: string[Permalink](#promptreference-title) Intended for UI and end-user contexts — optimized to be human-readable and easily understood,
even by those unfamiliar with domain-specific terminology. If not provided, the name should be used for display (except for [Tool](#tool),
where `annotations.title` should be given precedence over using `name`,
if present).  Inherited from BaseMetadata.title type: "ref/prompt"[Permalink](#promptreference-type)&#x20;

### `ResourceTemplateReference`

interface ResourceTemplateReference \{\
  [type](#resourcetemplatereference-type): "ref/resource";\
  [uri](#resourcetemplatereference-uri): string;\
}A reference to a resource or resource template definition.  type: "ref/resource"[Permalink](#resourcetemplatereference-type)  uri: string[Permalink](#resourcetemplatereference-uri) The URI or URI template of the resource.&#x20;
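
A server handling `completion/complete` can branch on `ref.type` to find candidate values. In this minimal sketch the lookup tables, the URI template `file:///{path}`, and `candidatesFor` are all hypothetical.

```typescript
type CompletionRef =
  | { type: "ref/prompt"; name: string; title?: string }
  | { type: "ref/resource"; uri: string };

type CandidateTable = { [owner: string]: { [argName: string]: string[] } };

// Hypothetical data: candidates keyed by prompt name or URI template.
const promptArgs: CandidateTable = { code_review: { language: ["python", "rust"] } };
const templateArgs: CandidateTable = { "file:///{path}": { path: ["example.txt"] } };

// Hypothetical helper: prompts are identified by `name`, resources by `uri`.
function candidatesFor(ref: CompletionRef, argName: string): string[] {
  const entry = ref.type === "ref/prompt" ? promptArgs[ref.name] : templateArgs[ref.uri];
  return entry?.[argName] ?? [];
}

console.log(candidatesFor({ type: "ref/resource", uri: "file:///{path}" }, "path"));
```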

## `elicitation/create`

### `ElicitRequest`

interface ElicitRequest \{\
  [method](#elicitrequest-method): "elicitation/create";\
  [params](#elicitrequest-params): [ElicitRequestParams](#elicitrequestparams);\
}A request from the server to elicit additional information from the user via the client.  <details> <summary>Example: Elicitation request[Permalink](#elicitrequest-example-elicitation-request)</summary><pre>`{  "method": "elicitation/create",  "params": {    "mode": "form",    "message": "Please provide your GitHub username",    "requestedSchema": {      "type": "object",      "properties": {        "name": {          "type": "string",          "title": "GitHub Username",          "description": "Your GitHub username"        }      },      "required": ["name"]    }  }} `Copy</pre> </details> method: "elicitation/create"[Permalink](#elicitrequest-method)  params: ElicitRequestParams[Permalink](#elicitrequest-params)&#x20;

### `ElicitRequestParams`

ElicitRequestParams: [ElicitRequestFormParams](#elicitrequestformparams) | [ElicitRequestURLParams](#elicitrequesturlparams)

The parameters for a request to elicit additional information from the user via the client.
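
Only the form variant allows `mode` to be omitted, so checking for `"url"` is enough to separate the two. The helper `describeElicitation` and its output format are hypothetical.

```typescript
// Trimmed variants: property schemas are left untyped.
type ElicitRequestParams =
  | {
      mode?: "form";
      message: string;
      requestedSchema: { type: "object"; properties: { [key: string]: unknown } };
    }
  | { mode: "url"; message: string; url: string };

// Hypothetical helper: describe what the client should present.
function describeElicitation(params: ElicitRequestParams): string {
  if (params.mode === "url") return `navigate: ${params.url}`;
  // `mode` is "form" or absent here, so requestedSchema is available.
  return `form: ${Object.keys(params.requestedSchema.properties).join(", ")}`;
}

console.log(
  describeElicitation({
    message: "Please provide your GitHub username",
    requestedSchema: { type: "object", properties: { name: { type: "string" } } },
  }),
); // form: name
```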

### `ElicitResult`

interface ElicitResult \{\
  [action](#elicitresult-action): "accept" | "decline" | "cancel";\
  [content](#elicitresult-content)?: \{ \[key: string]: string | number | boolean | string\[] };\
}The result returned by the client for an [elicitation/create](#elicitrequest) request.  <details> <summary>Example: Input single field[Permalink](#elicitresult-example-input-single-field)</summary><pre>`{  "action": "accept",  "content": {    "name": "octocat"  }} `Copy</pre> </details> <details> <summary>Example: Input multiple fields[Permalink](#elicitresult-example-input-multiple-fields)</summary><pre>`{  "action": "accept",  "content": {    "name": "Monalisa Octocat",    "email": "octocat@github.com",    "age": 30  }} `Copy</pre> </details> <details> <summary>Example: Accept URL mode (no content)[Permalink](#elicitresult-example-accept-url-mode-no-content)</summary><pre>`{  "action": "accept"} `Copy</pre> </details> action: "accept" | "decline" | "cancel"[Permalink](#elicitresult-action) The user action in response to the elicitation. <ul> <li>`"accept"`: User submitted the form/confirmed the action</li> <li>`"decline"`: User explicitly declined the action</li> <li>`"cancel"`: User dismissed without making an explicit choice</li> </ul>  content?: \{ \[key: string]: string | number | boolean | string\[] }[Permalink](#elicitresult-content) The submitted form data, only present when action is `"accept"` and mode was `"form"`.
Contains values matching the requested schema.
Omitted for out-of-band mode responses.&#x20;
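
A server reading this result has to handle all three actions and remember that an accepted URL-mode request carries no `content`. The sketch below shows one way to do so; `describeOutcome` and its return strings are hypothetical.

```typescript
interface ElicitResult {
  action: "accept" | "decline" | "cancel";
  content?: { [key: string]: string | number | boolean | string[] };
}

// Hypothetical helper: map a result to a short status string.
function describeOutcome(result: ElicitResult): string {
  switch (result.action) {
    case "accept":
      // Content is present for form mode and omitted for URL mode.
      return result.content
        ? `submitted: ${Object.keys(result.content).join(", ")}`
        : "accepted without content";
    case "decline":
      return "declined";
    case "cancel":
      return "dismissed";
  }
}

console.log(describeOutcome({ action: "accept", content: { name: "octocat" } })); // submitted: name
```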

### `BooleanSchema`

interface BooleanSchema \{\
  [type](#booleanschema-type): "boolean";\
  [title](#booleanschema-title)?: string;\
  [description](#booleanschema-description)?: string;\
  [default](#booleanschema-default)?: boolean;\
} <details> <summary>Example: Boolean input schema[Permalink](#booleanschema-example-boolean-input-schema)</summary><pre>`{  "type": "boolean",  "title": "Display Name",  "description": "Description text",  "default": false} `Copy</pre> </details> type: "boolean"[Permalink](#booleanschema-type)  title?: string[Permalink](#booleanschema-title)  description?: string[Permalink](#booleanschema-description)  default?: boolean[Permalink](#booleanschema-default)&#x20;

### `ElicitRequestFormParams`

interface ElicitRequestFormParams \{\
  [mode](#elicitrequestformparams-mode)?: "form";\
  [message](#elicitrequestformparams-message): string;\
  [requestedSchema](#elicitrequestformparams-requestedschema): \{\
    \$schema?: string;\
    type: "object";\
    properties: \{ \[key: string]: [PrimitiveSchemaDefinition](#primitiveschemadefinition) };\
    required?: string\[];\
  };\
}The parameters for a request to elicit non-sensitive information from the user via a form in the client.  <details> <summary>Example: Elicit single field[Permalink](#elicitrequestformparams-example-elicit-single-field)</summary><pre>`{  "mode": "form",  "message": "Please provide your GitHub username",  "requestedSchema": {    "type": "object",    "properties": {      "name": {        "type": "string"      }    },    "required": ["name"]  }} `Copy</pre> </details> <details> <summary>Example: Elicit multiple fields[Permalink](#elicitrequestformparams-example-elicit-multiple-fields)</summary><pre>`{  "mode": "form",  "message": "Please provide your contact information",  "requestedSchema": {    "type": "object",    "properties": {      "name": {        "type": "string",        "description": "Your full name"      },      "email": {        "type": "string",        "format": "email",        "description": "Your email address"      },      "age": {        "type": "number",        "minimum": 18,        "description": "Your age"      }    },    "required": ["name", "email"]  }} `Copy</pre> </details> mode?: "form"[Permalink](#elicitrequestformparams-mode) The elicitation mode.  message: string[Permalink](#elicitrequestformparams-message) The message to present to the user describing what information is being requested.  requestedSchema: \{    \$schema?: string;    type: "object";    properties: \{ \[key: string]: PrimitiveSchemaDefinition };    required?: string\[]; }[Permalink](#elicitrequestformparams-requestedschema) A restricted subset of JSON Schema.
Only top-level properties are allowed, without nesting.&#x20;
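
Because the schema is flat, submitted values can be checked in a single pass. This sketch checks only required fields and basic types (not ranges, formats, or enum membership); `checkFormContent` and its error strings are hypothetical.

```typescript
type FieldValue = string | number | boolean | string[];

// Trimmed: each property is reduced to its `type`.
interface RequestedSchema {
  type: "object";
  properties: { [key: string]: { type: "string" | "number" | "integer" | "boolean" | "array" } };
  required?: string[];
}

// Hypothetical helper: returns a list of problems; empty means none found.
function checkFormContent(schema: RequestedSchema, content: { [key: string]: FieldValue }): string[] {
  const errors: string[] = [];
  for (const key of schema.required ?? []) {
    if (!(key in content)) errors.push(`missing: ${key}`);
  }
  for (const key of Object.keys(content)) {
    const prop = schema.properties[key];
    if (!prop) continue; // Assumption: unknown keys are ignored.
    const value = content[key];
    const ok =
      prop.type === "array" ? Array.isArray(value)
      : prop.type === "integer" ? Number.isInteger(value)
      : typeof value === prop.type;
    if (!ok) errors.push(`wrong type: ${key}`);
  }
  return errors;
}

const contactSchema: RequestedSchema = {
  type: "object",
  properties: { name: { type: "string" }, email: { type: "string" }, age: { type: "number" } },
  required: ["name", "email"],
};
console.log(checkFormContent(contactSchema, { name: "Monalisa Octocat", age: "30" }));
```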

### `ElicitRequestURLParams`

interface ElicitRequestURLParams \{\
  [mode](#elicitrequesturlparams-mode): "url";\
  [message](#elicitrequesturlparams-message): string;\
  [url](#elicitrequesturlparams-url): string;\
}The parameters for a request to elicit information from the user via a URL in the client.  <details> <summary>Example: Elicit sensitive data[Permalink](#elicitrequesturlparams-example-elicit-sensitive-data)</summary><pre>`{  "mode": "url",  "url": "https://mcp.example.com/ui/set&#x5F;api&#x5F;key",  "message": "Please provide your API key to continue."} `Copy</pre> </details> mode: "url"[Permalink](#elicitrequesturlparams-mode) The elicitation mode.  message: string[Permalink](#elicitrequesturlparams-message) The message to present to the user explaining why the interaction is needed.  url: string[Permalink](#elicitrequesturlparams-url) The URL that the user should navigate to.&#x20;

### `EnumSchema`

EnumSchema:\
  | [SingleSelectEnumSchema](#singleselectenumschema)\
  | [MultiSelectEnumSchema](#multiselectenumschema)\
  | [LegacyTitledEnumSchema](#legacytitledenumschema)
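
The enum variants store their options in different places (`enum`, `oneOf`, `items.enum`, `items.anyOf`). A client could normalize them into one list before rendering, as sketched below; `Choice` and `toChoices` are hypothetical, and using the value as the label when no title exists is an assumption.

```typescript
interface TitledValue {
  const: string;
  title: string;
}

// Trimmed variants; the first covers both the untitled and legacy single-select forms.
type EnumSchema =
  | { type: "string"; enum: string[]; enumNames?: string[] }
  | { type: "string"; oneOf: TitledValue[] }
  | { type: "array"; items: { type: "string"; enum: string[] } }
  | { type: "array"; items: { anyOf: TitledValue[] } };

// Hypothetical UI model for one option.
interface Choice {
  value: string;
  label: string;
}

// Hypothetical helper: flatten any enum variant into value/label pairs.
function toChoices(schema: EnumSchema): Choice[] {
  const titled = (t: TitledValue): Choice => ({ value: t.const, label: t.title });
  if (schema.type === "array") {
    const items = schema.items;
    return "anyOf" in items
      ? items.anyOf.map(titled)
      : items.enum.map((v) => ({ value: v, label: v }));
  }
  if ("oneOf" in schema) return schema.oneOf.map(titled);
  const names = schema.enumNames;
  // Assumption: fall back to the value when no display name is given.
  return schema.enum.map((v, i) => ({ value: v, label: names?.[i] ?? v }));
}

console.log(toChoices({ type: "string", oneOf: [{ const: "#FF0000", title: "Red" }] }));
```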

### `LegacyTitledEnumSchema`

interface LegacyTitledEnumSchema \{\
  [type](#legacytitledenumschema-type): "string";\
  [title](#legacytitledenumschema-title)?: string;\
  [description](#legacytitledenumschema-description)?: string;\
  [enum](#legacytitledenumschema-enum): string\[];\
  [enumNames](#legacytitledenumschema-enumnames)?: string\[];\
  [default](#legacytitledenumschema-default)?: string;\
}Use [TitledSingleSelectEnumSchema](#titledsingleselectenumschema) instead.
This interface will be removed in a future version.  type: "string"[Permalink](#legacytitledenumschema-type)  title?: string[Permalink](#legacytitledenumschema-title)  description?: string[Permalink](#legacytitledenumschema-description)  enum: string\[][Permalink](#legacytitledenumschema-enum)  enumNames?: string\[][Permalink](#legacytitledenumschema-enumnames) (Legacy) Display names for enum values.
Non-standard according to JSON schema 2020-12.  default?: string[Permalink](#legacytitledenumschema-default)&#x20;
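
A minimal sketch of migrating a legacy schema to the `oneOf` form. It assumes `enumNames` lines up with `enum` by index and falls back to the value when a name is missing; `upgradeLegacyEnum` is hypothetical.

```typescript
interface LegacyTitledEnumSchema {
  type: "string";
  title?: string;
  description?: string;
  enum: string[];
  enumNames?: string[];
  default?: string;
}

interface TitledSingleSelectEnumSchema {
  type: "string";
  title?: string;
  description?: string;
  oneOf: { const: string; title: string }[];
  default?: string;
}

// Hypothetical helper: replace `enum` + `enumNames` with `oneOf`.
function upgradeLegacyEnum(legacy: LegacyTitledEnumSchema): TitledSingleSelectEnumSchema {
  const { enum: values, enumNames, ...rest } = legacy;
  return {
    ...rest,
    // Assumption: enumNames[i] is the label for values[i].
    oneOf: values.map((v, i) => ({ const: v, title: enumNames?.[i] ?? v })),
  };
}

console.log(upgradeLegacyEnum({ type: "string", enum: ["#FF0000"], enumNames: ["Red"] }));
```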

### `MultiSelectEnumSchema`

MultiSelectEnumSchema:\
  | [UntitledMultiSelectEnumSchema](#untitledmultiselectenumschema)\
  | [TitledMultiSelectEnumSchema](#titledmultiselectenumschema)

### `NumberSchema`

interface NumberSchema \{\
  [type](#numberschema-type): "number" | "integer";\
  [title](#numberschema-title)?: string;\
  [description](#numberschema-description)?: string;\
  [minimum](#numberschema-minimum)?: number;\
  [maximum](#numberschema-maximum)?: number;\
  [default](#numberschema-default)?: number;\
} <details> <summary>Example: Number input schema[Permalink](#numberschema-example-number-input-schema)</summary><pre>`{  "type": "number",  "title": "Display Name",  "description": "Description text",  "minimum": 0,  "maximum": 100,  "default": 50} `Copy</pre> </details> type: "number" | "integer"[Permalink](#numberschema-type)  title?: string[Permalink](#numberschema-title)  description?: string[Permalink](#numberschema-description)  minimum?: number[Permalink](#numberschema-minimum)  maximum?: number[Permalink](#numberschema-maximum)  default?: number[Permalink](#numberschema-default)&#x20;
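
A sketch of checking a value against this schema, assuming `minimum` and `maximum` are inclusive as in JSON Schema. The helper `isValidNumber` is hypothetical.

```typescript
// Trimmed to the fields that constrain the value.
interface NumberSchema {
  type: "number" | "integer";
  minimum?: number;
  maximum?: number;
}

// Hypothetical helper. Assumption: bounds are inclusive, as in JSON Schema.
function isValidNumber(schema: NumberSchema, value: number): boolean {
  if (!Number.isFinite(value)) return false; // JSON has no NaN or Infinity.
  if (schema.type === "integer" && !Number.isInteger(value)) return false;
  if (schema.minimum !== undefined && value < schema.minimum) return false;
  if (schema.maximum !== undefined && value > schema.maximum) return false;
  return true;
}

console.log(isValidNumber({ type: "number", minimum: 0, maximum: 100 }, 100)); // true
```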

### `PrimitiveSchemaDefinition`

PrimitiveSchemaDefinition:\
  | [StringSchema](#stringschema)\
  | [NumberSchema](#numberschema)\
  | [BooleanSchema](#booleanschema)\
  | [EnumSchema](#enumschema)

Restricted schema definitions for strings, numbers, booleans, and enums, without nested objects. The only arrays allowed are multi-select enums.

### `SingleSelectEnumSchema`

SingleSelectEnumSchema:\
  | [UntitledSingleSelectEnumSchema](#untitledsingleselectenumschema)\
  | [TitledSingleSelectEnumSchema](#titledsingleselectenumschema)

### `StringSchema`

interface StringSchema \{\
  [type](#stringschema-type): "string";\
  [title](#stringschema-title)?: string;\
  [description](#stringschema-description)?: string;\
  [minLength](#stringschema-minlength)?: number;\
  [maxLength](#stringschema-maxlength)?: number;\
  [format](#stringschema-format)?: "uri" | "email" | "date" | "date-time";\
  [default](#stringschema-default)?: string;\
} <details> <summary>Example: Email input schema[Permalink](#stringschema-example-email-input-schema)</summary><pre>`{  "type": "string",  "title": "Display Name",  "description": "Description text",  "minLength": 3,  "maxLength": 50,  "format": "email",  "default": "user@example.com"} `Copy</pre> </details> type: "string"[Permalink](#stringschema-type)  title?: string[Permalink](#stringschema-title)  description?: string[Permalink](#stringschema-description)  minLength?: number[Permalink](#stringschema-minlength)  maxLength?: number[Permalink](#stringschema-maxlength)  format?: "uri" | "email" | "date" | "date-time"[Permalink](#stringschema-format)  default?: string[Permalink](#stringschema-default)&#x20;
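
A sketch of the length constraints only (`format` is not checked). It assumes lengths are counted in Unicode code points rather than UTF-16 units; `hasValidLength` is hypothetical.

```typescript
// Trimmed to the length constraints.
interface StringSchema {
  type: "string";
  minLength?: number;
  maxLength?: number;
}

// Hypothetical helper. Assumption: length is measured in code points.
function hasValidLength(schema: StringSchema, value: string): boolean {
  // Array.from iterates by code point, so a surrogate pair counts once.
  const count = Array.from(value).length;
  if (schema.minLength !== undefined && count < schema.minLength) return false;
  if (schema.maxLength !== undefined && count > schema.maxLength) return false;
  return true;
}

console.log(hasValidLength({ type: "string", minLength: 3, maxLength: 50 }, "user@example.com")); // true
```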

### `TitledMultiSelectEnumSchema`

interface TitledMultiSelectEnumSchema \{\
  [type](#titledmultiselectenumschema-type): "array";\
  [title](#titledmultiselectenumschema-title)?: string;\
  [description](#titledmultiselectenumschema-description)?: string;\
  [minItems](#titledmultiselectenumschema-minitems)?: number;\
  [maxItems](#titledmultiselectenumschema-maxitems)?: number;\
  [items](#titledmultiselectenumschema-items): \{ anyOf: \{ const: string; title: string }\[] };\
  [default](#titledmultiselectenumschema-default)?: string\[];\
}Schema for multiple-selection enumeration with display titles for each option.  <details> <summary>Example: Titled color multi-select schema[Permalink](#titledmultiselectenumschema-example-titled-color-multi-select-schema)</summary><pre>`{  "type": "array",  "title": "Color Selection",  "description": "Choose your favorite colors",  "minItems": 1,  "maxItems": 2,  "items": {    "anyOf": [      { "const": "#FF0000", "title": "Red" },      { "const": "#00FF00", "title": "Green" },      { "const": "#0000FF", "title": "Blue" }    ]  },  "default": ["#FF0000", "#00FF00"]} `Copy</pre> </details> type: "array"[Permalink](#titledmultiselectenumschema-type)  title?: string[Permalink](#titledmultiselectenumschema-title) Optional title for the enum field.  description?: string[Permalink](#titledmultiselectenumschema-description) Optional description for the enum field.  minItems?: number[Permalink](#titledmultiselectenumschema-minitems) Minimum number of items to select.  maxItems?: number[Permalink](#titledmultiselectenumschema-maxitems) Maximum number of items to select.  items: \{ anyOf: \{ const: string; title: string }\[] }[Permalink](#titledmultiselectenumschema-items) Schema for array items with enum options and display labels.   Type Declaration <ul> <li> anyOf: \{ const: string; title: string }\[] Array of enum options with values and display labels. </li></ul> default?: string\[][Permalink](#titledmultiselectenumschema-default) Optional default value.&#x20;
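
A selection is made of `const` values, not `title` labels, and its size is bounded by `minItems` and `maxItems`. A minimal check might look like this; `isValidSelection` is hypothetical.

```typescript
// Trimmed to the fields that constrain the selection.
interface TitledMultiSelectEnumSchema {
  type: "array";
  minItems?: number;
  maxItems?: number;
  items: { anyOf: { const: string; title: string }[] };
}

// Hypothetical helper: check the item count, then membership in the options.
function isValidSelection(schema: TitledMultiSelectEnumSchema, selected: string[]): boolean {
  if (schema.minItems !== undefined && selected.length < schema.minItems) return false;
  if (schema.maxItems !== undefined && selected.length > schema.maxItems) return false;
  const allowed = new Set(schema.items.anyOf.map((option) => option.const));
  return selected.every((value) => allowed.has(value));
}

const colors: TitledMultiSelectEnumSchema = {
  type: "array",
  minItems: 1,
  maxItems: 2,
  items: {
    anyOf: [
      { const: "#FF0000", title: "Red" },
      { const: "#00FF00", title: "Green" },
      { const: "#0000FF", title: "Blue" },
    ],
  },
};
console.log(isValidSelection(colors, ["Red"])); // false: "Red" is a title, not a value
```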

### `TitledSingleSelectEnumSchema`

interface TitledSingleSelectEnumSchema \{\
  [type](#titledsingleselectenumschema-type): "string";\
  [title](#titledsingleselectenumschema-title)?: string;\
  [description](#titledsingleselectenumschema-description)?: string;\
  [oneOf](#titledsingleselectenumschema-oneof): \{ const: string; title: string }\[];\
  [default](#titledsingleselectenumschema-default)?: string;\
}Schema for single-selection enumeration with display titles for each option.  <details> <summary>Example: Titled color select schema[Permalink](#titledsingleselectenumschema-example-titled-color-select-schema)</summary><pre>`{  "type": "string",  "title": "Color Selection",  "description": "Choose your favorite color",  "oneOf": [    { "const": "#FF0000", "title": "Red" },    { "const": "#00FF00", "title": "Green" },    { "const": "#0000FF", "title": "Blue" }  ],  "default": "#FF0000"} `Copy</pre> </details> type: "string"[Permalink](#titledsingleselectenumschema-type)  title?: string[Permalink](#titledsingleselectenumschema-title) Optional title for the enum field.  description?: string[Permalink](#titledsingleselectenumschema-description) Optional description for the enum field.  oneOf: \{ const: string; title: string }\[][Permalink](#titledsingleselectenumschema-oneof) Array of enum options with values and display labels.   Type Declaration <ul> <li> const: string The enum value. </li> <li> title: string Display label for this option. </li></ul> default?: string[Permalink](#titledsingleselectenumschema-default) Optional default value.&#x20;

### `UntitledMultiSelectEnumSchema`

interface UntitledMultiSelectEnumSchema \{\
  [type](#untitledmultiselectenumschema-type): "array";\
  [title](#untitledmultiselectenumschema-title)?: string;\
  [description](#untitledmultiselectenumschema-description)?: string;\
  [minItems](#untitledmultiselectenumschema-minitems)?: number;\
  [maxItems](#untitledmultiselectenumschema-maxitems)?: number;\
  [items](#untitledmultiselectenumschema-items): \{ type: "string"; enum: string\[] };\
  [default](#untitledmultiselectenumschema-default)?: string\[];\
}Schema for multiple-selection enumeration without display titles for options.  <details> <summary>Example: Color multi-select schema[Permalink](#untitledmultiselectenumschema-example-color-multi-select-schema)</summary><pre>`{  "type": "array",  "title": "Color Selection",  "description": "Choose your favorite colors",  "minItems": 1,  "maxItems": 2,  "items": {    "type": "string",    "enum": ["Red", "Green", "Blue"]  },  "default": ["Red", "Green"]} `Copy</pre> </details> type: "array"[Permalink](#untitledmultiselectenumschema-type)  title?: string[Permalink](#untitledmultiselectenumschema-title) Optional title for the enum field.  description?: string[Permalink](#untitledmultiselectenumschema-description) Optional description for the enum field.  minItems?: number[Permalink](#untitledmultiselectenumschema-minitems) Minimum number of items to select.  maxItems?: number[Permalink](#untitledmultiselectenumschema-maxitems) Maximum number of items to select.  items: \{ type: "string"; enum: string\[] }[Permalink](#untitledmultiselectenumschema-items) Schema for the array items.   Type Declaration <ul> <li> type: "string"</li> <li> enum: string\[] Array of enum values to choose from. </li></ul> default?: string\[][Permalink](#untitledmultiselectenumschema-default) Optional default value.&#x20;

### `UntitledSingleSelectEnumSchema`

interface UntitledSingleSelectEnumSchema \{\
  [type](#untitledsingleselectenumschema-type): "string";\
  [title](#untitledsingleselectenumschema-title)?: string;\
  [description](#untitledsingleselectenumschema-description)?: string;\
  [enum](#untitledsingleselectenumschema-enum): string\[];\
  [default](#untitledsingleselectenumschema-default)?: string;\
}Schema for single-selection enumeration without display titles for options.  <details> <summary>Example: Color select schema[Permalink](#untitledsingleselectenumschema-example-color-select-schema)</summary><pre>`{  "type": "string",  "title": "Color Selection",  "description": "Choose your favorite color",  "enum": ["Red", "Green", "Blue"],  "default": "Red"} `Copy</pre> </details> type: "string"[Permalink](#untitledsingleselectenumschema-type)  title?: string[Permalink](#untitledsingleselectenumschema-title) Optional title for the enum field.  description?: string[Permalink](#untitledsingleselectenumschema-description) Optional description for the enum field.  enum: string\[][Permalink](#untitledsingleselectenumschema-enum) Array of enum values to choose from.  default?: string[Permalink](#untitledsingleselectenumschema-default) Optional default value.&#x20;

## `notifications/cancelled`

### `CancelledNotification`

interface CancelledNotification \{\
  [jsonrpc](#cancellednotification-jsonrpc): "2.0";\
  [method](#cancellednotification-method): "notifications/cancelled";\
  [params](#cancellednotification-params): [CancelledNotificationParams](#cancellednotificationparams);\
}This notification is sent by the client to indicate that it is cancelling a request it previously issued. On stdio, the server also sends this notification, solely to terminate a [subscriptions/listen](#subscriptionslistenrequest) stream: it references the ID of the `subscriptions/listen` request that opened the stream. Servers MUST NOT use this notification to cancel any other request. The request SHOULD still be in-flight, but due to communication latency, it is always possible that this notification MAY arrive after the request has already finished. This notification indicates that the result will be unused, so any associated processing SHOULD cease.  <details> <summary>Example: User-requested cancellation[Permalink](#cancellednotification-example-user-requested-cancellation)</summary><pre>`{  "jsonrpc": "2.0",  "method": "notifications/cancelled",  "params": {    "requestId": "123",    "reason": "User requested cancellation"  }} `Copy</pre> </details> jsonrpc: "2.0"[Permalink](#cancellednotification-jsonrpc)  Inherited from [JSONRPCNotification](#jsonrpcnotification).[jsonrpc](#jsonrpcnotification-jsonrpc) method: "notifications/cancelled"[Permalink](#cancellednotification-method)  Overrides [JSONRPCNotification](#jsonrpcnotification).[method](#jsonrpcnotification-method) params: CancelledNotificationParams[Permalink](#cancellednotification-params)  Overrides [JSONRPCNotification](#jsonrpcnotification).[params](#jsonrpcnotification-params)

### `CancelledNotificationParams`

interface CancelledNotificationParams \{\
  [\_meta](#cancellednotificationparams-_meta)?: [NotificationMetaObject](#notificationmetaobject);\
  [requestId](#cancellednotificationparams-requestid): [RequestId](#requestid);\
  [reason](#cancellednotificationparams-reason)?: string;\
}Parameters for a `notifications/cancelled` notification.  <details> <summary>Example: User-requested cancellation[Permalink](#cancellednotificationparams-example-user-requested-cancellation)</summary><pre>`{  "requestId": "123",  "reason": "User requested cancellation"} `Copy</pre> </details> \_meta?: NotificationMetaObject[Permalink](#cancellednotificationparams-_meta)  Inherited from [NotificationParams](#notificationparams).[\_meta](#notificationparams-_meta) requestId: RequestId[Permalink](#cancellednotificationparams-requestid) The ID of the request to cancel. This MUST correspond to the ID of a request the client previously issued.  reason?: string[Permalink](#cancellednotificationparams-reason) An optional string describing the reason for the cancellation. This MAY be logged or presented to the user.&#x20;
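
Because a cancellation may arrive after the request has finished, a server has to tolerate IDs it is no longer tracking. A minimal sketch using the standard `AbortController`, assuming `RequestId` is a string or number; the `InFlightRequests` class is hypothetical.

```typescript
type RequestId = string | number; // assumption: see RequestId for the definition

interface CancelledNotificationParams {
  requestId: RequestId;
  reason?: string;
}

// Hypothetical registry of requests the server is still processing.
class InFlightRequests {
  private readonly controllers = new Map<RequestId, AbortController>();

  // Registers a request and returns a signal its handler can observe.
  start(id: RequestId): AbortSignal {
    const controller = new AbortController();
    this.controllers.set(id, controller);
    return controller.signal;
  }

  // Forgets a request once its processing has completed.
  finish(id: RequestId): void {
    this.controllers.delete(id);
  }

  // Aborts the request if it is still running. Returns false for a late
  // cancellation, which is ignored rather than treated as an error.
  cancel(params: CancelledNotificationParams): boolean {
    const controller = this.controllers.get(params.requestId);
    if (controller === undefined) return false;
    controller.abort(params.reason);
    this.controllers.delete(params.requestId);
    return true;
  }
}

const inFlight = new InFlightRequests();
const signal = inFlight.start("123");
inFlight.cancel({ requestId: "123", reason: "User requested cancellation" });
console.log(signal.aborted); // true
```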

## `notifications/message`

### `LoggingMessageNotification`

interface LoggingMessageNotification \{\
  [jsonrpc](#loggingmessagenotification-jsonrpc): "2.0";\
  [method](#loggingmessagenotification-method): "notifications/message";\
  [params](#loggingmessagenotification-params): [LoggingMessageNotificationParams](#loggingmessagenotificationparams);\
}JSONRPCNotification of a log message passed from server to client. The client opts in by setting `"io.modelcontextprotocol/logLevel"` in a request's `_meta`.   DeprecatedDeprecated as of protocol version 2026-07-28 (SEP-2577).
Remains in the specification for at least twelve months; see the
deprecated features registry.  <details> <summary>Example: Log database connection failed[Permalink](#loggingmessagenotification-example-log-database-connection-failed)</summary><pre>`{  "jsonrpc": "2.0",  "method": "notifications/message",  "params": {    "level": "error",    "logger": "database",    "data": {      "error": "Connection failed",      "details": {        "host": "localhost",        "port": 5432      }    }  }} `Copy</pre> </details> jsonrpc: "2.0"[Permalink](#loggingmessagenotification-jsonrpc)  Inherited from [JSONRPCNotification](#jsonrpcnotification).[jsonrpc](#jsonrpcnotification-jsonrpc) method: "notifications/message"[Permalink](#loggingmessagenotification-method)  Overrides [JSONRPCNotification](#jsonrpcnotification).[method](#jsonrpcnotification-method) params: LoggingMessageNotificationParams[Permalink](#loggingmessagenotification-params)  Overrides [JSONRPCNotification](#jsonrpcnotification).[params](#jsonrpcnotification-params)

### `LoggingMessageNotificationParams`

interface LoggingMessageNotificationParams \{\
  [\_meta](#loggingmessagenotificationparams-_meta)?: [NotificationMetaObject](#notificationmetaobject);\
  [level](#loggingmessagenotificationparams-level): [LoggingLevel](#logginglevel);\
  [logger](#loggingmessagenotificationparams-logger)?: string;\
  [data](#loggingmessagenotificationparams-data): unknown;\
}Parameters for a `notifications/message` notification.   DeprecatedDeprecated as of protocol version 2026-07-28 (SEP-2577).
Remains in the specification for at least twelve months; see the
deprecated features registry.  <details> <summary>Example: Log database connection failed[Permalink](#loggingmessagenotificationparams-example-log-database-connection-failed)</summary><pre>`{  "level": "error",  "logger": "database",  "data": {    "error": "Connection failed",    "details": {      "host": "localhost",      "port": 5432    }  }} `Copy</pre> </details> \_meta?: NotificationMetaObject[Permalink](#loggingmessagenotificationparams-_meta)  Inherited from [NotificationParams](#notificationparams).[\_meta](#notificationparams-_meta) level: LoggingLevel[Permalink](#loggingmessagenotificationparams-level) The severity of this log message.  logger?: string[Permalink](#loggingmessagenotificationparams-logger) An optional name of the logger issuing this message.  data: unknown[Permalink](#loggingmessagenotificationparams-data) The data to be logged, such as a string message or an object. Any JSON serializable type is allowed here.&#x20;
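
Since `data` is typed `unknown`, a client cannot assume it is a string. A small sketch of rendering these parameters as one log line; the `formatLogMessage` helper, the output layout, and modelling `LoggingLevel` as a plain string are all assumptions.

```typescript
interface LoggingMessageNotificationParams {
  level: string; // assumption: simplified stand-in for LoggingLevel
  logger?: string;
  data: unknown;
}

// Hypothetical helper: strings pass through unchanged, and any other
// JSON value is serialized.
function formatLogMessage(params: LoggingMessageNotificationParams): string {
  const text =
    typeof params.data === "string" ? params.data : JSON.stringify(params.data);
  const source = params.logger === undefined ? "" : ` ${params.logger}`;
  return `[${params.level}]${source}: ${text}`;
}

console.log(
  formatLogMessage({
    level: "error",
    logger: "database",
    data: { error: "Connection failed" },
  }),
); // [error] database: {"error":"Connection failed"}
```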

## `notifications/progress`

### `ProgressNotification`

interface ProgressNotification \{\
  [jsonrpc](#progressnotification-jsonrpc): "2.0";\
  [method](#progressnotification-method): "notifications/progress";\
  [params](#progressnotification-params): [ProgressNotificationParams](#progressnotificationparams);\
}An out-of-band notification used to inform the receiver of a progress update for a long-running request.  <details> <summary>Example: Progress message[Permalink](#progressnotification-example-progress-message)</summary><pre>`{  "jsonrpc": "2.0",  "method": "notifications/progress",  "params": {    "progressToken": "oivaizmir",    "progress": 50,    "total": 100,    "message": "Reticulating splines..."  }} `Copy</pre> </details> jsonrpc: "2.0"[Permalink](#progressnotification-jsonrpc)  Inherited from [JSONRPCNotification](#jsonrpcnotification).[jsonrpc](#jsonrpcnotification-jsonrpc) method: "notifications/progress"[Permalink](#progressnotification-method)  Overrides [JSONRPCNotification](#jsonrpcnotification).[method](#jsonrpcnotification-method) params: ProgressNotificationParams[Permalink](#progressnotification-params)  Overrides [JSONRPCNotification](#jsonrpcnotification).[params](#jsonrpcnotification-params)

### `ProgressNotificationParams`

interface ProgressNotificationParams \{\
  [\_meta](#progressnotificationparams-_meta)?: [NotificationMetaObject](#notificationmetaobject);\
  [progressToken](#progressnotificationparams-progresstoken): [ProgressToken](#progresstoken);\
  [progress](#progressnotificationparams-progress): number;\
  [total](#progressnotificationparams-total)?: number;\
  [message](#progressnotificationparams-message)?: string;\
}Parameters for a [notifications/progress](#progressnotification) notification.  <details> <summary>Example: Progress message[Permalink](#progressnotificationparams-example-progress-message)</summary><pre>`{  "progressToken": "oivaizmir",  "progress": 50,  "total": 100,  "message": "Reticulating splines..."} `Copy</pre> </details> \_meta?: NotificationMetaObject[Permalink](#progressnotificationparams-_meta)  Inherited from [NotificationParams](#notificationparams).[\_meta](#notificationparams-_meta) progressToken: ProgressToken[Permalink](#progressnotificationparams-progresstoken) The progress token which was given in the initial request, used to associate this notification with the request that is proceeding.  progress: number[Permalink](#progressnotificationparams-progress) The progress thus far. This should increase every time progress is made, even if the total is unknown.  total?: number[Permalink](#progressnotificationparams-total) Total number of items to process (or total progress required), if known.  message?: string[Permalink](#progressnotificationparams-message) An optional message describing the current progress.&#x20;
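
A receiver might track the latest value per token and show a percentage only when `total` is known. In this sketch, `ProgressTracker` is hypothetical, `ProgressToken` is assumed to be a string or number, and dropping non-increasing updates is a design choice rather than a stated requirement.

```typescript
type ProgressToken = string | number; // assumption: see ProgressToken

interface ProgressNotificationParams {
  progressToken: ProgressToken;
  progress: number;
  total?: number;
  message?: string;
}

// Hypothetical tracker that turns progress notifications into display text.
class ProgressTracker {
  private readonly latest = new Map<ProgressToken, number>();

  // Returns the text to show, or undefined if progress did not increase.
  update(params: ProgressNotificationParams): string | undefined {
    const previous = this.latest.get(params.progressToken);
    if (previous !== undefined && params.progress <= previous) return undefined;
    this.latest.set(params.progressToken, params.progress);

    // A missing or zero total falls back to the raw progress value.
    const amount = params.total
      ? `${Math.round((params.progress / params.total) * 100)}%`
      : `${params.progress}`;
    return params.message ? `${amount} ${params.message}` : amount;
  }
}

const tracker = new ProgressTracker();
console.log(
  tracker.update({
    progressToken: "oivaizmir",
    progress: 50,
    total: 100,
    message: "Reticulating splines...",
  }),
); // 50% Reticulating splines...
```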

## `notifications/prompts/list_changed`

### `PromptListChangedNotification`

interface PromptListChangedNotification \{\
  [jsonrpc](#promptlistchangednotification-jsonrpc): "2.0";\
  [method](#promptlistchangednotification-method): "notifications/prompts/list_changed";\
  [params](#promptlistchangednotification-params)?: [NotificationParams](#notificationparams);\
}An optional notification from the server to the client, informing it that the list of prompts it offers has changed. This is only delivered on a [subscriptions/listen](#subscriptionslistenrequest) stream when the client requested it via the `promptsListChanged` filter field.  <details> <summary>Example: Prompts list changed[Permalink](#promptlistchangednotification-example-prompts-list-changed)</summary><pre>`{  "jsonrpc": "2.0",  "method": "notifications/prompts/list_changed",  "params": {    "_meta": {      "io.modelcontextprotocol/subscriptionId": "listen-1"    }  }} `Copy</pre> </details> jsonrpc: "2.0"[Permalink](#promptlistchangednotification-jsonrpc)  Inherited from [JSONRPCNotification](#jsonrpcnotification).[jsonrpc](#jsonrpcnotification-jsonrpc) method: "notifications/prompts/list_changed"[Permalink](#promptlistchangednotification-method)  Overrides [JSONRPCNotification](#jsonrpcnotification).[method](#jsonrpcnotification-method) params?: NotificationParams[Permalink](#promptlistchangednotification-params)  Overrides [JSONRPCNotification](#jsonrpcnotification).[params](#jsonrpcnotification-params)

## `notifications/resources/list_changed`

### `ResourceListChangedNotification`

interface ResourceListChangedNotification \{\
  [jsonrpc](#resourcelistchangednotification-jsonrpc): "2.0";\
  [method](#resourcelistchangednotification-method): "notifications/resources/list_changed";\
  [params](#resourcelistchangednotification-params)?: [NotificationParams](#notificationparams);\
}An optional notification from the server to the client, informing it that the list of resources it can read from has changed. This is only delivered on a [subscriptions/listen](#subscriptionslistenrequest) stream when the client requested it via the `resourcesListChanged` filter field.  <details> <summary>Example: Resources list changed[Permalink](#resourcelistchangednotification-example-resources-list-changed)</summary><pre>`{  "jsonrpc": "2.0",  "method": "notifications/resources/list_changed",  "params": {    "_meta": {      "io.modelcontextprotocol/subscriptionId": "listen-1"    }  }} `Copy</pre> </details> jsonrpc: "2.0"[Permalink](#resourcelistchangednotification-jsonrpc)  Inherited from [JSONRPCNotification](#jsonrpcnotification).[jsonrpc](#jsonrpcnotification-jsonrpc) method: "notifications/resources/list_changed"[Permalink](#resourcelistchangednotification-method)  Overrides [JSONRPCNotification](#jsonrpcnotification).[method](#jsonrpcnotification-method) params?: NotificationParams[Permalink](#resourcelistchangednotification-params)  Overrides [JSONRPCNotification](#jsonrpcnotification).[params](#jsonrpcnotification-params)

## `notifications/resources/updated`

### `ResourceUpdatedNotification`

interface ResourceUpdatedNotification \{\
  [jsonrpc](#resourceupdatednotification-jsonrpc): "2.0";\
  [method](#resourceupdatednotification-method): "notifications/resources/updated";\
  [params](#resourceupdatednotification-params): [ResourceUpdatedNotificationParams](#resourceupdatednotificationparams);\
}A notification from the server to the client, informing it that a resource has changed and may need to be read again. This is only sent for resources the client opted in to via the `resourceSubscriptions` field of a [subscriptions/listen](#subscriptionslistenrequest) request.  <details> <summary>Example: File resource updated notification[Permalink](#resourceupdatednotification-example-file-resource-updated-notification)</summary><pre>`{  "jsonrpc": "2.0",  "method": "notifications/resources/updated",  "params": {    "_meta": {      "io.modelcontextprotocol/subscriptionId": "listen-1"    },    "uri": "file:///project/src/main.rs"  }} `Copy</pre> </details> jsonrpc: "2.0"[Permalink](#resourceupdatednotification-jsonrpc)  Inherited from [JSONRPCNotification](#jsonrpcnotification).[jsonrpc](#jsonrpcnotification-jsonrpc) method: "notifications/resources/updated"[Permalink](#resourceupdatednotification-method)  Overrides [JSONRPCNotification](#jsonrpcnotification).[method](#jsonrpcnotification-method) params: ResourceUpdatedNotificationParams[Permalink](#resourceupdatednotification-params)  Overrides [JSONRPCNotification](#jsonrpcnotification).[params](#jsonrpcnotification-params)

### `ResourceUpdatedNotificationParams`

interface ResourceUpdatedNotificationParams \{\
  [\_meta](#resourceupdatednotificationparams-_meta)?: [NotificationMetaObject](#notificationmetaobject);\
  [uri](#resourceupdatednotificationparams-uri): string;\
}Parameters for a `notifications/resources/updated` notification.  <details> <summary>Example: File resource updated[Permalink](#resourceupdatednotificationparams-example-file-resource-updated)</summary><pre>`{  "uri": "file:///project/src/main.rs"} `Copy</pre> </details> \_meta?: NotificationMetaObject[Permalink](#resourceupdatednotificationparams-_meta)  Inherited from [NotificationParams](#notificationparams).[\_meta](#notificationparams-_meta) uri: string[Permalink](#resourceupdatednotificationparams-uri) The URI of the resource that has been updated. This might be a sub-resource of the one that the client actually subscribed to.&#x20;

## `notifications/subscriptions/acknowledged`

### `SubscriptionsAcknowledgedNotification`

interface SubscriptionsAcknowledgedNotification \{\
  [jsonrpc](#subscriptionsacknowledgednotification-jsonrpc): "2.0";\
  [method](#subscriptionsacknowledgednotification-method): "notifications/subscriptions/acknowledged";\
  [params](#subscriptionsacknowledgednotification-params): [SubscriptionsAcknowledgedNotificationParams](#subscriptionsacknowledgednotificationparams);\
}Sent by the server to acknowledge that a [subscriptions/listen](#subscriptionslistenrequest) subscription has been
established and to report which notification types it agreed to honor. This notification MUST be the first message the server sends carrying the
subscription's ID in `io.modelcontextprotocol/subscriptionId`. The server MUST
NOT send any notification on the subscription before acknowledging it. On
stdio, where every subscription shares one channel, this ordering is defined
per subscription ID and not per channel: messages belonging to other
subscriptions MAY be interleaved before it.  <details> <summary>Example: Listen acknowledged[Permalink](#subscriptionsacknowledgednotification-example-listen-acknowledged)</summary><pre>`{  "jsonrpc": "2.0",  "method": "notifications/subscriptions/acknowledged",  "params": {    "_meta": {      "io.modelcontextprotocol/subscriptionId": "listen-1"    },    "notifications": {      "toolsListChanged": true,      "resourceSubscriptions": ["file:///project/config.json"]    }  }} `Copy</pre> </details> jsonrpc: "2.0"[Permalink](#subscriptionsacknowledgednotification-jsonrpc)  Inherited from [JSONRPCNotification](#jsonrpcnotification).[jsonrpc](#jsonrpcnotification-jsonrpc) method: "notifications/subscriptions/acknowledged"[Permalink](#subscriptionsacknowledgednotification-method)  Overrides [JSONRPCNotification](#jsonrpcnotification).[method](#jsonrpcnotification-method) params: SubscriptionsAcknowledgedNotificationParams[Permalink](#subscriptionsacknowledgednotification-params)  Overrides [JSONRPCNotification](#jsonrpcnotification).[params](#jsonrpcnotification-params)
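
One way a server could enforce this ordering on a shared channel is to track acknowledgement per subscription ID. A minimal sketch; `SubscriptionChannel` and its `write` callback are hypothetical.

```typescript
type RequestId = string | number;

interface OutgoingNotification {
  jsonrpc: "2.0";
  method: string;
  params: { [key: string]: unknown };
}

const SUBSCRIPTION_ID = "io.modelcontextprotocol/subscriptionId";

// Hypothetical sender shared by all subscriptions on one channel.
class SubscriptionChannel {
  private readonly acknowledged = new Set<RequestId>();
  private readonly write: (message: OutgoingNotification) => void;

  constructor(write: (message: OutgoingNotification) => void) {
    this.write = write;
  }

  // Sends the acknowledgement and opens this subscription for notifications.
  acknowledge(id: RequestId, notifications: object): void {
    this.send(id, "notifications/subscriptions/acknowledged", { notifications });
    this.acknowledged.add(id);
  }

  // Refuses to send on a subscription that has not been acknowledged yet.
  notify(id: RequestId, method: string, params: object = {}): void {
    if (!this.acknowledged.has(id)) {
      throw new Error(`subscription ${id} has not been acknowledged`);
    }
    this.send(id, method, params);
  }

  // Tags the message with its subscription ID in _meta.
  private send(id: RequestId, method: string, params: object): void {
    this.write({
      jsonrpc: "2.0",
      method,
      params: { ...params, _meta: { [SUBSCRIPTION_ID]: id } },
    });
  }
}

const sent: OutgoingNotification[] = [];
const channel = new SubscriptionChannel((message) => sent.push(message));
channel.acknowledge("listen-1", { toolsListChanged: true });
channel.notify("listen-1", "notifications/tools/list_changed");
```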

### `SubscriptionsAcknowledgedNotificationParams`

interface SubscriptionsAcknowledgedNotificationParams \{\
  [\_meta](#subscriptionsacknowledgednotificationparams-_meta)?: [NotificationMetaObject](#notificationmetaobject);\
  [notifications](#subscriptionsacknowledgednotificationparams-notifications): [SubscriptionFilter](#subscriptionfilter);\
}Parameters for a [notifications/subscriptions/acknowledged](#subscriptionsacknowledgednotification) notification.  \_meta?: NotificationMetaObject[Permalink](#subscriptionsacknowledgednotificationparams-_meta)  Inherited from [NotificationParams](#notificationparams).[\_meta](#notificationparams-_meta) notifications: SubscriptionFilter[Permalink](#subscriptionsacknowledgednotificationparams-notifications) The subset of requested notification types the server agreed to honor.
Only includes notification types the server actually supports; if the
client requested an unsupported type (e.g., `promptsListChanged` when
the server has no prompts), it is omitted from this set.&#x20;
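
Since unsupported types are omitted rather than reported, a client could compare its request with the acknowledgement to see which list-change notifications it will not receive. This sketch assumes the three list-change fields of `SubscriptionFilter` are optional booleans; `declinedFlags` is a hypothetical helper.

```typescript
// Assumption: simplified view of SubscriptionFilter, list-change flags only.
interface ListChangeFilter {
  toolsListChanged?: boolean;
  promptsListChanged?: boolean;
  resourcesListChanged?: boolean;
}

const FLAGS = [
  "toolsListChanged",
  "promptsListChanged",
  "resourcesListChanged",
] as const;

// Hypothetical helper: flags the client requested but the server left out.
function declinedFlags(
  requested: ListChangeFilter,
  honored: ListChangeFilter,
): string[] {
  return FLAGS.filter((flag) => requested[flag] === true && honored[flag] !== true);
}

const declined = declinedFlags(
  { toolsListChanged: true, promptsListChanged: true },
  { toolsListChanged: true },
);
console.log(declined.join(", ")); // promptsListChanged
```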

## `notifications/tools/list_changed`

### `ToolListChangedNotification`

interface ToolListChangedNotification \{\
  [jsonrpc](#toollistchangednotification-jsonrpc): "2.0";\
  [method](#toollistchangednotification-method): "notifications/tools/list_changed";\
  [params](#toollistchangednotification-params)?: [NotificationParams](#notificationparams);\
}An optional notification from the server to the client, informing it that the list of tools it offers has changed. This is only delivered on a [subscriptions/listen](#subscriptionslistenrequest) stream when the client requested it via the `toolsListChanged` filter field.  <details> <summary>Example: Tools list changed[Permalink](#toollistchangednotification-example-tools-list-changed)</summary><pre>`{  "jsonrpc": "2.0",  "method": "notifications/tools/list_changed",  "params": {    "_meta": {      "io.modelcontextprotocol/subscriptionId": "listen-1"    }  }} `Copy</pre> </details> jsonrpc: "2.0"[Permalink](#toollistchangednotification-jsonrpc)  Inherited from [JSONRPCNotification](#jsonrpcnotification).[jsonrpc](#jsonrpcnotification-jsonrpc) method: "notifications/tools/list_changed"[Permalink](#toollistchangednotification-method)  Overrides [JSONRPCNotification](#jsonrpcnotification).[method](#jsonrpcnotification-method) params?: NotificationParams[Permalink](#toollistchangednotification-params)  Overrides [JSONRPCNotification](#jsonrpcnotification).[params](#jsonrpcnotification-params)
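
The prompt, resource, and tool `list_changed` notifications signal a change without carrying the new list. A client that caches these lists might drop the stale entry and fetch it again later. The `ListCache` class below is a hypothetical sketch of that approach.

```typescript
type ListKind = "prompts" | "resources" | "tools";

const LIST_CHANGED = new Map<string, ListKind>([
  ["notifications/prompts/list_changed", "prompts"],
  ["notifications/resources/list_changed", "resources"],
  ["notifications/tools/list_changed", "tools"],
]);

// Hypothetical client-side cache of server-provided lists.
class ListCache {
  private readonly lists = new Map<ListKind, unknown[]>();

  set(kind: ListKind, items: unknown[]): void {
    this.lists.set(kind, items);
  }

  get(kind: ListKind): unknown[] | undefined {
    return this.lists.get(kind);
  }

  // Evicts the matching list and returns its kind.
  // Other notification methods leave the cache untouched.
  handle(method: string): ListKind | undefined {
    const kind = LIST_CHANGED.get(method);
    if (kind !== undefined) this.lists.delete(kind);
    return kind;
  }
}

const listCache = new ListCache();
listCache.set("prompts", [{ name: "code_review" }]);
listCache.set("tools", []);
console.log(listCache.handle("notifications/tools/list_changed")); // tools
```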

## Multi Round-Trip

### `InputRequests`

InputRequests: anyA map of server-initiated requests that the client must fulfill.
Keys are server-assigned identifiers; values are the request objects.  <details> <summary>Example: Elicitation and sampling input requests[Permalink](#inputrequests-example-elicitation-and-sampling-input-requests)</summary><pre>`{  "github_login": {    "method": "elicitation/create",    "params": {      "mode": "form",      "message": "Please provide your GitHub username",      "requestedSchema": {        "type": "object",        "properties": {          "name": {            "type": "string"          }        },        "required": ["name"]      }    }  },  "capital_of_france": {    "method": "sampling/createMessage",    "params": {      "messages": [        {          "role": "user",          "content": {            "type": "text",            "text": "What is the capital of France?"          }        }      ],      "maxTokens": 100    }  }} `Copy</pre> </details>

### `InputRequiredResult`

interface InputRequiredResult \{\
  [\_meta](#inputrequiredresult-_meta)?: [ResultMetaObject](#resultmetaobject);\
  [resultType](#inputrequiredresult-resulttype): string;\
  [inputRequests](#inputrequiredresult-inputrequests)?: [InputRequests](#inputrequests);\
  [requestState](#inputrequiredresult-requeststate)?: string;\
  \[key: string]: unknown;\
}An InputRequiredResult sent by the server to indicate that additional input is needed
before the request can be completed. At least one of `inputRequests` or `requestState` MUST be present.  <details> <summary>Example: InputRequiredResult with elicitation and sampling input requests and request state[Permalink](#inputrequiredresult-example-inputrequiredresult-with-elicitation-and-sampling-input-requests-and-request-state)</summary><pre>`{  "resultType": "input_required",  "inputRequests": {    "github_login": {      "method": "elicitation/create",      "params": {        "message": "Please provide your GitHub username",        "requestedSchema": {          "type": "object",          "properties": {            "name": {              "type": "string"            }          },          "required": ["name"]        }      }    },    "capital_of_france": {      "method": "sampling/createMessage",      "params": {        "messages": [          {            "role": "user",            "content": {              "type": "text",              "text": "What is the capital of France?"            }          }        ],        "maxTokens": 100      }    }  },  "requestState": "eyJsb2NhdGlvbiI6Ik5ldyBZb3JrIn0"} `Copy</pre> </details> <details> <summary>Example: InputRequiredResult with request state only (load shedding)[Permalink](#inputrequiredresult-example-inputrequiredresult-with-request-state-only-load-shedding)</summary><pre>`{  "resultType": "input_required",  "requestState": "eyJwcm9ncmVzcyI6IjUwJSIsInN0YXRlIjoicHJvY2Vzc2luZyJ9"} `Copy</pre> </details> \_meta?: ResultMetaObject[Permalink](#inputrequiredresult-_meta)  Inherited from [Result](#result).[\_meta](#result-_meta) resultType: string[Permalink](#inputrequiredresult-resulttype) Indicates the type of the result, which allows the client to determine
how to parse the result object. Servers implementing this protocol version MUST include this field.
For backward compatibility, when a client receives a result from a
server implementing an earlier protocol version (which does not include `resultType`), the client MUST treat the absent field as `"complete"`.  Inherited from [Result](#result).[resultType](#result-resulttype) inputRequests?: InputRequests[Permalink](#inputrequiredresult-inputrequests)  requestState?: string[Permalink](#inputrequiredresult-requeststate)&#x20;
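
The two rules here (default an absent `resultType` to `"complete"`, and require `inputRequests` or `requestState`) can be combined into one check. A minimal sketch, where `isInputRequired` is hypothetical and throwing on a malformed result is an assumed policy:

```typescript
// Loosely typed result as decoded off the wire; resultType is optional
// because servers on earlier protocol versions omit it.
interface IncomingResult {
  resultType?: string;
  inputRequests?: unknown;
  requestState?: string;
  [key: string]: unknown;
}

// Hypothetical helper: true when the server needs more input.
function isInputRequired(result: IncomingResult): boolean {
  const resultType = result.resultType ?? "complete";
  if (resultType !== "input_required") return false;
  if (result.inputRequests === undefined && result.requestState === undefined) {
    // Assumption: a result violating the MUST is surfaced as an error.
    throw new Error("input_required needs inputRequests or requestState");
  }
  return true;
}

console.log(isInputRequired({ messages: [] })); // false
console.log(isInputRequired({ resultType: "input_required", requestState: "abc" })); // true
```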

### `InputResponses`

InputResponses: anyA map of client responses to server-initiated requests.
Keys correspond to the keys in the [InputRequests](#inputrequests) map;
values are the client's result for each request.  <details> <summary>Example: Elicitation and sampling input responses[Permalink](#inputresponses-example-elicitation-and-sampling-input-responses)</summary><pre>`{  "github_login": {    "action": "accept",    "content": {      "name": "octocat"    }  },  "capital_of_france": {    "role": "assistant",    "content": {      "type": "text",      "text": "The capital of France is Paris."    },    "model": "claude-3-sonnet-20240307",    "stopReason": "endTurn"  }} `Copy</pre> </details>
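
A client could build this map by dispatching each input request on its `method` and storing the result under the same key. The sketch assumes each request has the `method`/`params` shape seen in the examples; `buildInputResponses` and the handlers are hypothetical, and synchronous for brevity.

```typescript
// Assumption: shape inferred from the InputRequests examples.
interface InputRequest {
  method: string;
  params?: unknown;
}

type InputHandler = (params: unknown) => unknown;

// Hypothetical helper: answers every request under its server-assigned key.
function buildInputResponses(
  requests: Record<string, InputRequest>,
  handlers: Map<string, InputHandler>,
): Record<string, unknown> {
  const responses: Record<string, unknown> = {};
  for (const [key, request] of Object.entries(requests)) {
    const handler = handlers.get(request.method);
    if (handler === undefined) {
      throw new Error(`no handler for ${request.method}`);
    }
    responses[key] = handler(request.params);
  }
  return responses;
}

// Stub handler standing in for a real form shown to the user.
const handlers = new Map<string, InputHandler>([
  ["elicitation/create", () => ({ action: "accept", content: { name: "octocat" } })],
]);

const responses = buildInputResponses(
  { github_login: { method: "elicitation/create" } },
  handlers,
);
console.log(JSON.stringify(responses));
```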

## `prompts/get`

### `GetPromptRequest`

interface GetPromptRequest \{\
  [jsonrpc](#getpromptrequest-jsonrpc): "2.0";\
  [id](#getpromptrequest-id): [RequestId](#requestid);\
  [method](#getpromptrequest-method): "prompts/get";\
  [params](#getpromptrequest-params): [GetPromptRequestParams](#getpromptrequestparams);\
}Used by the client to get a prompt provided by the server.  <details> <summary>Example: Get prompt request[Permalink](#getpromptrequest-example-get-prompt-request)</summary><pre>`{  "jsonrpc": "2.0",  "id": "get-prompt-example",  "method": "prompts/get",  "params": {    "_meta": {      "io.modelcontextprotocol/protocolVersion": "2026-07-28",      "io.modelcontextprotocol/clientInfo": {        "name": "ExampleClient",        "version": "1.0.0"      },      "io.modelcontextprotocol/clientCapabilities": {}    },    "name": "code_review",    "arguments": {      "code": "def hello():\n    print('world')"    }  }} `Copy</pre> </details> jsonrpc: "2.0"[Permalink](#getpromptrequest-jsonrpc)  Inherited from [JSONRPCRequest](#jsonrpcrequest).[jsonrpc](#jsonrpcrequest-jsonrpc) id: RequestId[Permalink](#getpromptrequest-id)  Inherited from [JSONRPCRequest](#jsonrpcrequest).[id](#jsonrpcrequest-id) method: "prompts/get"[Permalink](#getpromptrequest-method)  Overrides [JSONRPCRequest](#jsonrpcrequest).[method](#jsonrpcrequest-method) params: GetPromptRequestParams[Permalink](#getpromptrequest-params)  Overrides [JSONRPCRequest](#jsonrpcrequest).[params](#jsonrpcrequest-params)

### `GetPromptRequestParams`

interface GetPromptRequestParams \{\
  [\_meta](#getpromptrequestparams-_meta): [RequestMetaObject](#requestmetaobject);\
  [inputResponses](#getpromptrequestparams-inputresponses)?: [InputResponses](#inputresponses);\
  [requestState](#getpromptrequestparams-requeststate)?: string;\
  [name](#getpromptrequestparams-name): string;\
  [arguments](#getpromptrequestparams-arguments)?: \{ \[key: string]: string };\
}Parameters for a `prompts/get` request.  <details> <summary>Example: Get code review prompt[Permalink](#getpromptrequestparams-example-get-code-review-prompt)</summary><pre>`{  "_meta": {    "io.modelcontextprotocol/protocolVersion": "2026-07-28",    "io.modelcontextprotocol/clientInfo": {      "name": "ExampleClient",      "version": "1.0.0"    },    "io.modelcontextprotocol/clientCapabilities": {}  },  "name": "code_review",  "arguments": {    "code": "def hello():\n    print('world')"  }} `Copy</pre> </details> \_meta: RequestMetaObject[Permalink](#getpromptrequestparams-_meta)  Inherited from [InputResponseRequestParams](#inputresponserequestparams).[\_meta](#inputresponserequestparams-_meta) inputResponses?: InputResponses[Permalink](#getpromptrequestparams-inputresponses)  Inherited from [InputResponseRequestParams](#inputresponserequestparams).[inputResponses](#inputresponserequestparams-inputresponses) requestState?: string[Permalink](#getpromptrequestparams-requeststate)  Inherited from [InputResponseRequestParams](#inputresponserequestparams).[requestState](#inputresponserequestparams-requeststate) name: string[Permalink](#getpromptrequestparams-name) The name of the prompt or prompt template.  arguments?: \{ \[key: string]: string }[Permalink](#getpromptrequestparams-arguments) Arguments to use for templating the prompt.&#x20;

### `GetPromptResultResponse`

interface GetPromptResultResponse \{\
  [jsonrpc](#getpromptresultresponse-jsonrpc): "2.0";\
  [id](#getpromptresultresponse-id): [RequestId](#requestid);\
  [result](#getpromptresultresponse-result): [InputRequiredResult](#inputrequiredresult) | [GetPromptResult](#getpromptresult);\
}A successful response from the server for a [prompts/get](#getpromptrequest) request.  <details> <summary>Example: Get prompt result response[Permalink](#getpromptresultresponse-example-get-prompt-result-response)</summary><pre>`{  "jsonrpc": "2.0",  "id": "get-prompt-example",  "result": {    "resultType": "complete",    "description": "Code review prompt",    "messages": [      {        "role": "user",        "content": {          "type": "text",          "text": "Please review this Python code:\ndef hello():\n    print('world')"        }      }    ]  }} `Copy</pre> </details> jsonrpc: "2.0"[Permalink](#getpromptresultresponse-jsonrpc)  Inherited from [JSONRPCResultResponse](#jsonrpcresultresponse).[jsonrpc](#jsonrpcresultresponse-jsonrpc) id: RequestId[Permalink](#getpromptresultresponse-id)  Inherited from [JSONRPCResultResponse](#jsonrpcresultresponse).[id](#jsonrpcresultresponse-id) result: InputRequiredResult | GetPromptResult[Permalink](#getpromptresultresponse-result)  Overrides [JSONRPCResultResponse](#jsonrpcresultresponse).[result](#jsonrpcresultresponse-result)
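
When `result` is an `InputRequiredResult`, the `inputResponses` and `requestState` fields of `GetPromptRequestParams` suggest how a follow-up request is formed. The sketch assumes the client repeats the original `name` and `arguments` and echoes `requestState` unchanged; `buildRetryParams` is a hypothetical helper and the `_meta` type is simplified.

```typescript
interface GetPromptRequestParams {
  _meta: Record<string, unknown>; // assumption: simplified RequestMetaObject
  inputResponses?: Record<string, unknown>;
  requestState?: string;
  name: string;
  arguments?: { [key: string]: string };
}

// Hypothetical helper: rebuilds the params from scratch so that responses
// and state from an earlier round are not carried over by accident.
function buildRetryParams(
  original: GetPromptRequestParams,
  result: { requestState?: string },
  inputResponses?: Record<string, unknown>,
): GetPromptRequestParams {
  const retry: GetPromptRequestParams = {
    _meta: original._meta,
    name: original.name,
  };
  if (original.arguments !== undefined) retry.arguments = original.arguments;
  if (inputResponses !== undefined) retry.inputResponses = inputResponses;
  // Assumption: requestState is echoed back exactly as received.
  if (result.requestState !== undefined) retry.requestState = result.requestState;
  return retry;
}

const retryParams = buildRetryParams(
  { _meta: {}, name: "code_review", arguments: { code: "print('world')" } },
  { requestState: "eyJsb2NhdGlvbiI6Ik5ldyBZb3JrIn0" },
  { github_login: { action: "accept", content: { name: "octocat" } } },
);
console.log(retryParams.requestState);
```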

### `GetPromptResult`

interface GetPromptResult \{\
  [\_meta](#getpromptresult-_meta)?: [ResultMetaObject](#resultmetaobject);\
  [resultType](#getpromptresult-resulttype): string;\
  [description](#getpromptresult-description)?: string;\
  [messages](#getpromptresult-messages): [PromptMessage](#promptmessage)\[];\
  \[key: string]: unknown;\
}The result returned by the server for a [prompts/get](#getpromptrequest) request.  <details> <summary>Example: Code review prompt[Permalink](#getpromptresult-example-code-review-prompt)</summary><pre>`{  "resultType": "complete",  "description": "Code review prompt",  "messages": [    {      "role": "user",      "content": {        "type": "text",        "text": "Please review this Python code:\ndef hello():\n    print('world')"      }    }  ]} `Copy</pre> </details> \_meta?: ResultMetaObject[Permalink](#getpromptresult-_meta)  Inherited from [Result](#result).[\_meta](#result-_meta) resultType: string[Permalink](#getpromptresult-resulttype) Indicates the type of the result, which allows the client to determine
how to parse the result object. Servers implementing this protocol version MUST include this field.
For backward compatibility, when a client receives a result from a
server implementing an earlier protocol version (which does not include `resultType`), the client MUST treat the absent field as `"complete"`.  Inherited from [Result](#result).[resultType](#result-resulttype) description?: string[Permalink](#getpromptresult-description) An optional description for the prompt.  messages: PromptMessage\[][Permalink](#getpromptresult-messages)&#x20;

### `PromptMessage`

interface PromptMessage \{\
  [role](#promptmessage-role): [Role](#role);\
  [content](#promptmessage-content): [ContentBlock](#contentblock);\
}Describes a message returned as part of a prompt. This is similar to [SamplingMessage](#samplingmessage), but also supports the embedding of
resources from the MCP server.  role: Role[Permalink](#promptmessage-role)  content: ContentBlock[Permalink](#promptmessage-content)&#x20;

## `prompts/list`

### `ListPromptsRequest`

interface ListPromptsRequest \{\
  [jsonrpc](#listpromptsrequest-jsonrpc): "2.0";\
  [id](#listpromptsrequest-id): [RequestId](#requestid);\
  [params](#listpromptsrequest-params): [PaginatedRequestParams](#paginatedrequestparams);\
  [method](#listpromptsrequest-method): "prompts/list";\
}Sent from the client to request a list of prompts and prompt templates the server has.  <details> <summary>Example: List prompts request[Permalink](#listpromptsrequest-example-list-prompts-request)</summary><pre>`{  "jsonrpc": "2.0",  "id": "list-prompts-example",  "method": "prompts/list",  "params": {    "_meta": {      "io.modelcontextprotocol/protocolVersion": "2026-07-28",      "io.modelcontextprotocol/clientInfo": {        "name": "ExampleClient",        "version": "1.0.0"      },      "io.modelcontextprotocol/clientCapabilities": {}    }  }} `Copy</pre> </details> jsonrpc: "2.0"[Permalink](#listpromptsrequest-jsonrpc)  Inherited from PaginatedRequest.jsonrpc id: RequestId[Permalink](#listpromptsrequest-id)  Inherited from PaginatedRequest.id params: PaginatedRequestParams[Permalink](#listpromptsrequest-params)  Inherited from PaginatedRequest.params method: "prompts/list"[Permalink](#listpromptsrequest-method)  Overrides PaginatedRequest.method

### `ListPromptsResultResponse`

interface ListPromptsResultResponse \{\
  [jsonrpc](#listpromptsresultresponse-jsonrpc): "2.0";\
  [id](#listpromptsresultresponse-id): [RequestId](#requestid);\
  [result](#listpromptsresultresponse-result): [ListPromptsResult](#listpromptsresult);\
}A successful response from the server for a [prompts/list](#listpromptsrequest) request.  <details> <summary>Example: List prompts result response[Permalink](#listpromptsresultresponse-example-list-prompts-result-response)</summary><pre>`{  "jsonrpc": "2.0",  "id": "list-prompts-example",  "result": {    "resultType": "complete",    "prompts": [      {        "name": "code_review",        "title": "Request Code Review",        "description": "Asks the LLM to analyze code quality and suggest improvements",        "arguments": [          {            "name": "code",            "description": "The code to review",            "required": true          }        ],        "icons": [          {            "src": "https://example.com/review-icon.svg",            "mimeType": "image/svg+xml",            "sizes": ["any"]          }        ]      }    ],    "nextCursor": "next-page-cursor",    "ttlMs": 600000,    "cacheScope": "public"  }} `Copy</pre> </details> jsonrpc: "2.0"[Permalink](#listpromptsresultresponse-jsonrpc)  Inherited from [JSONRPCResultResponse](#jsonrpcresultresponse).[jsonrpc](#jsonrpcresultresponse-jsonrpc) id: RequestId[Permalink](#listpromptsresultresponse-id)  Inherited from [JSONRPCResultResponse](#jsonrpcresultresponse).[id](#jsonrpcresultresponse-id) result: ListPromptsResult[Permalink](#listpromptsresultresponse-result)  Overrides [JSONRPCResultResponse](#jsonrpcresultresponse).[result](#jsonrpcresultresponse-result)

### `ListPromptsResult`

interface ListPromptsResult \{\
  [\_meta](#listpromptsresult-_meta)?: [ResultMetaObject](#resultmetaobject);\
  [resultType](#listpromptsresult-resulttype): string;\
  [nextCursor](#listpromptsresult-nextcursor)?: string;\
  [ttlMs](#listpromptsresult-ttlms): number;\
  [cacheScope](#listpromptsresult-cachescope): "public" | "private";\
  [prompts](#listpromptsresult-prompts): [Prompt](#prompt)\[];\
  \[key: string]: unknown;\
}The result returned by the server for a [prompts/list](#listpromptsrequest) request.  <details> <summary>Example: Prompts list with cursor and TTL[Permalink](#listpromptsresult-example-prompts-list-with-cursor-and-ttl)</summary><pre>`{  "resultType": "complete",  "prompts": [    {      "name": "code_review",      "title": "Request Code Review",      "description": "Asks the LLM to analyze code quality and suggest improvements",      "arguments": [        {          "name": "code",          "description": "The code to review",          "required": true        }      ],      "icons": [        {          "src": "https://example.com/review-icon.svg",          "mimeType": "image/svg+xml",          "sizes": ["any"]        }      ]    }  ],  "nextCursor": "next-page-cursor",  "ttlMs": 600000,  "cacheScope": "public"} `Copy</pre> </details> \_meta?: ResultMetaObject[Permalink](#listpromptsresult-_meta)  Inherited from PaginatedResult.\_meta resultType: string[Permalink](#listpromptsresult-resulttype) Indicates the type of the result, which allows the client to determine
how to parse the result object. Servers implementing this protocol version MUST include this field.
For backward compatibility, when a client receives a result from a
server implementing an earlier protocol version (which does not include `resultType`), the client MUST treat the absent field as `"complete"`.  Inherited from PaginatedResult.resultType nextCursor?: string[Permalink](#listpromptsresult-nextcursor) An opaque token representing the pagination position after the last returned result.
If present, there may be more results available.  Inherited from PaginatedResult.nextCursor ttlMs: number[Permalink](#listpromptsresult-ttlms) A hint from the server indicating how long (in milliseconds) the
client MAY cache this response before re-fetching. Semantics are
analogous to HTTP Cache-Control max-age. <ul> <li>If 0, The response SHOULD be considered immediately stale,
The client MAY re-fetch every time the result is needed.</li> <li>If positive, the client SHOULD consider the result fresh for this many
milliseconds after receiving the response.</li> </ul>  Inherited from CacheableResult.ttlMs cacheScope: "public" | "private"[Permalink](#listpromptsresult-cachescope) Indicates the intended scope of the cached response, analogous to HTTP `Cache-Control: public` vs `Cache-Control: private`. <ul> <li>`"public"`: The response does not contain user-specific data. Any
client or intermediary (e.g., shared gateway, caching proxy) MAY cache
the response and serve it across authorization contexts.</li> <li>`"private"`: The response MAY be cached and reused only within the
same authorization context. Caches MUST NOT be shared across
authorization contexts (e.g., a different access token requires a
different cache).</li> </ul>  Inherited from CacheableResult.cacheScope prompts: Prompt\[][Permalink](#listpromptsresult-prompts)&#x20;
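
One way to consume `nextCursor` is to keep requesting pages until the field is absent. In this sketch, `FetchPage` stands in for whatever transport sends `prompts/list`, and `PromptPage` keeps only the two fields the loop needs; both names and `listAllPrompts` are hypothetical.

```typescript
// Hypothetical subset of ListPromptsResult.
interface PromptPage {
  prompts: { name: string }[];
  nextCursor?: string;
}

// Hypothetical transport: sends prompts/list with the given cursor.
type FetchPage = (cursor?: string) => Promise<PromptPage>;

async function listAllPrompts(fetchPage: FetchPage): Promise<{ name: string }[]> {
  const all: { name: string }[] = [];
  let cursor: string | undefined;
  do {
    const page: PromptPage = await fetchPage(cursor);
    all.push(...page.prompts);
    // The token is opaque: it is echoed back, never parsed or modified.
    cursor = page.nextCursor;
  } while (cursor !== undefined);
  return all;
}
```

The loop stops on the absence of `nextCursor` rather than on an empty page, because only the cursor signals that more results may be available.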

### `Prompt`

interface Prompt \{\
  [icons](#prompt-icons)?: [Icon](#icon)\[];\
  [name](#prompt-name): string;\
  [title](#prompt-title)?: string;\
  [description](#prompt-description)?: string;\
  [arguments](#prompt-arguments)?: [PromptArgument](#promptargument)\[];\
  [\_meta](#prompt-_meta)?: [MetaObject](#metaobject);\
}A prompt or prompt template that the server offers.  icons?: Icon\[][Permalink](#prompt-icons) Optional set of sized icons that the client can display in a user interface. Clients that support rendering icons MUST support at least the following MIME types: <ul> <li>`image/png` - PNG images (safe, universal compatibility)</li> <li>`image/jpeg` (and `image/jpg`) - JPEG images (safe, universal compatibility)</li> </ul> Clients that support rendering icons SHOULD also support: <ul> <li>`image/svg+xml` - SVG images (scalable but requires security precautions)</li> <li>`image/webp` - WebP images (modern, efficient format)</li> </ul>  Inherited from Icons.icons name: string[Permalink](#prompt-name) Intended for programmatic or logical use, but used as a display name in past specs or fallback (if title isn't present).  Inherited from BaseMetadata.name title?: string[Permalink](#prompt-title) Intended for UI and end-user contexts — optimized to be human-readable and easily understood,
even by those unfamiliar with domain-specific terminology. If not provided, the name should be used for display (except for [Tool](#tool),
where `annotations.title` should be given precedence over using `name`,
if present).  Inherited from BaseMetadata.title description?: string[Permalink](#prompt-description) An optional description of what this prompt provides  arguments?: PromptArgument\[][Permalink](#prompt-arguments) A list of arguments to use for templating the prompt.  \_meta?: MetaObject[Permalink](#prompt-_meta)&#x20;
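
The display rules for `title`, `name`, and `icons` might be applied as in this sketch. The `Icon` fields are taken from the examples in this section, `displayName` and `pickIcon` are hypothetical helpers, and choosing the first supported icon is an assumption rather than a rule from the schema.

```typescript
// Simplified Icon, limited to the fields seen in the examples.
interface Icon {
  src: string;
  mimeType?: string;
  sizes?: string[];
}

// MIME types that every icon-rendering client MUST support.
const BASELINE_TYPES = ["image/png", "image/jpeg", "image/jpg"];

// Hypothetical helper: prefer `title`, fall back to `name`.
function displayName(item: { name: string; title?: string }): string {
  return item.title ?? item.name;
}

// Hypothetical helper. Assumption: the first icon with a supported type wins.
// `extraTypes` lets a client opt in to formats such as SVG or WebP.
function pickIcon(icons: Icon[] = [], extraTypes: string[] = []): Icon | undefined {
  const supported = new Set([...BASELINE_TYPES, ...extraTypes]);
  return icons.find((icon) => icon.mimeType !== undefined && supported.has(icon.mimeType));
}

const reviewIcons: Icon[] = [
  { src: "https://example.com/review-icon.svg", mimeType: "image/svg+xml", sizes: ["any"] },
];
const baselineIcon = pickIcon(reviewIcons); // undefined: SVG is not in the baseline set
const svgIcon = pickIcon(reviewIcons, ["image/svg+xml"]);
```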

### `PromptArgument`

interface PromptArgument \{\
  [name](#promptargument-name): string;\
  [title](#promptargument-title)?: string;\
  [description](#promptargument-description)?: string;\
  [required](#promptargument-required)?: boolean;\
}Describes an argument that a prompt can accept.  name: string[Permalink](#promptargument-name) Intended for programmatic or logical use, but used as a display name in past specs or fallback (if title isn't present).  Inherited from BaseMetadata.name title?: string[Permalink](#promptargument-title) Intended for UI and end-user contexts — optimized to be human-readable and easily understood,
even by those unfamiliar with domain-specific terminology. If not provided, the name should be used for display (except for [Tool](#tool),
where `annotations.title` should be given precedence over using `name`,
if present).  Inherited from BaseMetadata.title description?: string[Permalink](#promptargument-description) A human-readable description of the argument.  required?: boolean[Permalink](#promptargument-required) Whether this argument must be provided.&#x20;
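
A client could use `required` to check user input before requesting a prompt. This sketch assumes that an absent `required` means the argument is optional and that supplied values are strings keyed by `name`; `missingArguments` and the `language` argument are hypothetical.

```typescript
interface PromptArgument {
  name: string;
  title?: string;
  description?: string;
  required?: boolean;
}

// Hypothetical helper: returns the names of required arguments with no supplied value.
// Assumption: an absent `required` is treated as false.
function missingArguments(declared: PromptArgument[], supplied: Record<string, string>): string[] {
  return declared
    .filter((arg) => arg.required === true)
    .filter((arg) => !Object.prototype.hasOwnProperty.call(supplied, arg.name))
    .map((arg) => arg.name);
}

const declaredArgs: PromptArgument[] = [
  { name: "code", description: "The code to review", required: true },
  { name: "language" }, // hypothetical optional argument
];
const missing = missingArguments(declaredArgs, { language: "rust" }); // ["code"]
```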

## `resources/list`

### `ListResourcesRequest`

interface ListResourcesRequest \{\
  [jsonrpc](#listresourcesrequest-jsonrpc): "2.0";\
  [id](#listresourcesrequest-id): [RequestId](#requestid);\
  [params](#listresourcesrequest-params): [PaginatedRequestParams](#paginatedrequestparams);\
  [method](#listresourcesrequest-method): "resources/list";\
}Sent from the client to request a list of resources the server has.  <details> <summary>Example: List resources request[Permalink](#listresourcesrequest-example-list-resources-request)</summary><pre>`{  "jsonrpc": "2.0",  "id": "list-resources-example",  "method": "resources/list",  "params": {    "_meta": {      "io.modelcontextprotocol/protocolVersion": "2026-07-28",      "io.modelcontextprotocol/clientInfo": {        "name": "ExampleClient",        "version": "1.0.0"      },      "io.modelcontextprotocol/clientCapabilities": {}    }  }} `Copy</pre> </details> jsonrpc: "2.0"[Permalink](#listresourcesrequest-jsonrpc)  Inherited from PaginatedRequest.jsonrpc id: RequestId[Permalink](#listresourcesrequest-id)  Inherited from PaginatedRequest.id params: PaginatedRequestParams[Permalink](#listresourcesrequest-params)  Inherited from PaginatedRequest.params method: "resources/list"[Permalink](#listresourcesrequest-method)  Overrides PaginatedRequest.method

### `ListResourcesResultResponse`

interface ListResourcesResultResponse \{\
  [jsonrpc](#listresourcesresultresponse-jsonrpc): "2.0";\
  [id](#listresourcesresultresponse-id): [RequestId](#requestid);\
  [result](#listresourcesresultresponse-result): [ListResourcesResult](#listresourcesresult);\
}A successful response from the server for a [resources/list](#listresourcesrequest) request.  <details> <summary>Example: List resources result response[Permalink](#listresourcesresultresponse-example-list-resources-result-response)</summary><pre>`{  "jsonrpc": "2.0",  "id": "list-resources-example",  "result": {    "resultType": "complete",    "resources": [      {        "uri": "file:///project/src/main.rs",        "name": "main.rs",        "title": "Rust Software Application Main File",        "description": "Primary application entry point",        "mimeType": "text/x-rust",        "icons": [          {            "src": "https://example.com/rust-file-icon.png",            "mimeType": "image/png",            "sizes": ["48x48"]          }        ]      }    ],    "nextCursor": "eyJwYWdlIjogM30=",    "ttlMs": 600000,    "cacheScope": "private"  }} `Copy</pre> </details> jsonrpc: "2.0"[Permalink](#listresourcesresultresponse-jsonrpc)  Inherited from [JSONRPCResultResponse](#jsonrpcresultresponse).[jsonrpc](#jsonrpcresultresponse-jsonrpc) id: RequestId[Permalink](#listresourcesresultresponse-id)  Inherited from [JSONRPCResultResponse](#jsonrpcresultresponse).[id](#jsonrpcresultresponse-id) result: ListResourcesResult[Permalink](#listresourcesresultresponse-result)  Overrides [JSONRPCResultResponse](#jsonrpcresultresponse).[result](#jsonrpcresultresponse-result)

### `ListResourcesResult`

interface ListResourcesResult \{\
  [\_meta](#listresourcesresult-_meta)?: [ResultMetaObject](#resultmetaobject);\
  [resultType](#listresourcesresult-resulttype): string;\
  [nextCursor](#listresourcesresult-nextcursor)?: string;\
  [ttlMs](#listresourcesresult-ttlms): number;\
  [cacheScope](#listresourcesresult-cachescope): "public" | "private";\
  [resources](#listresourcesresult-resources): [Resource](#resource)\[];\
  \[key: string]: unknown;\
}The result returned by the server for a [resources/list](#listresourcesrequest) request.  <details> <summary>Example: Resources list with cursor and TTL[Permalink](#listresourcesresult-example-resources-list-with-cursor-and-ttl)</summary><pre>`{  "resultType": "complete",  "resources": [    {      "uri": "file:///project/src/main.rs",      "name": "main.rs",      "title": "Rust Software Application Main File",      "description": "Primary application entry point",      "mimeType": "text/x-rust",      "icons": [        {          "src": "https://example.com/rust-file-icon.png",          "mimeType": "image/png",          "sizes": ["48x48"]        }      ]    }  ],  "nextCursor": "eyJwYWdlIjogM30=",  "ttlMs": 600000,  "cacheScope": "private"} `Copy</pre> </details> \_meta?: ResultMetaObject[Permalink](#listresourcesresult-_meta)  Inherited from PaginatedResult.\_meta resultType: string[Permalink](#listresourcesresult-resulttype) Indicates the type of the result, which allows the client to determine
how to parse the result object. Servers implementing this protocol version MUST include this field.
For backward compatibility, when a client receives a result from a
server implementing an earlier protocol version (which does not include `resultType`), the client MUST treat the absent field as `"complete"`.  Inherited from PaginatedResult.resultType nextCursor?: string[Permalink](#listresourcesresult-nextcursor) An opaque token representing the pagination position after the last returned result.
If present, there may be more results available.  Inherited from PaginatedResult.nextCursor ttlMs: number[Permalink](#listresourcesresult-ttlms) A hint from the server indicating how long (in milliseconds) the
client MAY cache this response before re-fetching. Semantics are
analogous to HTTP Cache-Control max-age. <ul> <li>If 0, The response SHOULD be considered immediately stale,
The client MAY re-fetch every time the result is needed.</li> <li>If positive, the client SHOULD consider the result fresh for this many
milliseconds after receiving the response.</li> </ul>  Inherited from CacheableResult.ttlMs cacheScope: "public" | "private"[Permalink](#listresourcesresult-cachescope) Indicates the intended scope of the cached response, analogous to HTTP `Cache-Control: public` vs `Cache-Control: private`. <ul> <li>`"public"`: The response does not contain user-specific data. Any
client or intermediary (e.g., shared gateway, caching proxy) MAY cache
the response and serve it across authorization contexts.</li> <li>`"private"`: The response MAY be cached and reused only within the
same authorization context. Caches MUST NOT be shared across
authorization contexts (e.g., a different access token requires a
different cache).</li> </ul>  Inherited from CacheableResult.cacheScope resources: Resource\[][Permalink](#listresourcesresult-resources)&#x20;
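
The cursor in the example, `eyJwYWdlIjogM30=`, is the base64 encoding of `{"page": 3}`. A server might produce such tokens as sketched here, assuming 1-based pages over an in-memory list; `encodeCursor`, `decodeCursor`, and `listPage` are hypothetical, and the schema does not prescribe any cursor format.

```typescript
// Hypothetical cursor format: base64 of a small JSON object holding a page number.
function encodeCursor(page: number): string {
  return btoa(`{"page": ${page}}`);
}

// Assumption: pages are 1-based, and no cursor means the first page.
function decodeCursor(cursor?: string): number {
  if (cursor === undefined) return 1;
  const page = JSON.parse(atob(cursor)).page;
  if (!Number.isInteger(page) || page < 1) throw new Error("invalid cursor");
  return page;
}

function listPage<T>(
  items: T[],
  pageSize: number,
  cursor?: string,
): { resources: T[]; nextCursor?: string } {
  const page = decodeCursor(cursor);
  const start = (page - 1) * pageSize;
  const resources = items.slice(start, start + pageSize);
  // Include nextCursor only when items remain after this page.
  return start + pageSize < items.length
    ? { resources, nextCursor: encodeCursor(page + 1) }
    : { resources };
}

const secondPage = listPage(["a", "b", "c"], 1, encodeCursor(2));
// secondPage.nextCursor is "eyJwYWdlIjogM30="
```

Only the server decodes the token; clients should treat it as opaque, which leaves the server free to change the format.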

### `Resource`

interface Resource \{\
  [icons](#resource-icons)?: [Icon](#icon)\[];\
  [name](#resource-name): string;\
  [title](#resource-title)?: string;\
  [uri](#resource-uri): string;\
  [description](#resource-description)?: string;\
  [mimeType](#resource-mimetype)?: string;\
  [annotations](#resource-annotations)?: [Annotations](#annotations);\
  [size](#resource-size)?: number;\
  [\_meta](#resource-_meta)?: [MetaObject](#metaobject);\
}A known resource that the server is capable of reading.  <details> <summary>Example: File resource with annotations[Permalink](#resource-example-file-resource-with-annotations)</summary><pre>`{  "uri": "file:///project/README.md",  "name": "README.md",  "title": "Project Documentation",  "mimeType": "text/markdown",  "annotations": {    "audience": ["user"],    "priority": 0.8,    "lastModified": "2025-01-12T15:00:58Z"  }} `Copy</pre> </details> icons?: Icon\[][Permalink](#resource-icons) Optional set of sized icons that the client can display in a user interface. Clients that support rendering icons MUST support at least the following MIME types: <ul> <li>`image/png` - PNG images (safe, universal compatibility)</li> <li>`image/jpeg` (and `image/jpg`) - JPEG images (safe, universal compatibility)</li> </ul> Clients that support rendering icons SHOULD also support: <ul> <li>`image/svg+xml` - SVG images (scalable but requires security precautions)</li> <li>`image/webp` - WebP images (modern, efficient format)</li> </ul>  Inherited from Icons.icons name: string[Permalink](#resource-name) Intended for programmatic or logical use, but used as a display name in past specs or fallback (if title isn't present).  Inherited from BaseMetadata.name title?: string[Permalink](#resource-title) Intended for UI and end-user contexts — optimized to be human-readable and easily understood,
even by those unfamiliar with domain-specific terminology. If not provided, the name should be used for display (except for [Tool](#tool),
where `annotations.title` should be given precedence over using `name`,
if present).  Inherited from BaseMetadata.title uri: string[Permalink](#resource-uri) The URI of this resource.  description?: string[Permalink](#resource-description) A description of what this resource represents. This can be used by clients to improve the LLM's understanding of available resources. It can be thought of like a "hint" to the model.  mimeType?: string[Permalink](#resource-mimetype) The MIME type of this resource, if known.  annotations?: Annotations[Permalink](#resource-annotations) Optional annotations for the client.  size?: number[Permalink](#resource-size) The size of the raw resource content, in bytes (i.e., before base64 encoding or any tokenization), if known. This can be used by Hosts to display file sizes and estimate context window usage.  \_meta?: MetaObject[Permalink](#resource-_meta)&#x20;
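
Because `size` counts raw bytes, a host has to convert it before reasoning about transfer size or context usage. In this sketch, the base64 length follows from padded base64 emitting 4 characters per 3 bytes, while the ratio of 4 bytes per token is only an assumed rough heuristic. `estimateUsage` is a hypothetical helper.

```typescript
// Assumption: a rough heuristic; real tokenizers vary by model and content.
const BYTES_PER_TOKEN = 4;

// Hypothetical helper: returns undefined when the server did not report a size.
function estimateUsage(resource: {
  size?: number;
}): { base64Chars: number; approxTokens: number } | undefined {
  if (resource.size === undefined) return undefined;
  return {
    // Padded base64 encodes each group of up to 3 bytes as 4 characters.
    base64Chars: 4 * Math.ceil(resource.size / 3),
    approxTokens: Math.ceil(resource.size / BYTES_PER_TOKEN),
  };
}

const usage = estimateUsage({ size: 1000 }); // { base64Chars: 1336, approxTokens: 250 }
```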

## `resources/read`

### `ReadResourceRequest`

interface ReadResourceRequest \{\
  [jsonrpc](#readresourcerequest-jsonrpc): "2.0";\
  [id](#readresourcerequest-id): [RequestId](#requestid);\
  [method](#readresourcerequest-method): "resources/read";\
  [params](#readresourcerequest-params): [ReadResourceRequestParams](#readresourcerequestparams);\
}Sent from the client to the server, to read a specific resource URI.  <details> <summary>Example: Read resource request[Permalink](#readresourcerequest-example-read-resource-request)</summary><pre>`{  "jsonrpc": "2.0",  "id": "read-resource-example",  "method": "resources/read",  "params": {    "_meta": {      "io.modelcontextprotocol/protocolVersion": "2026-07-28",      "io.modelcontextprotocol/clientInfo": {        "name": "ExampleClient",        "version": "1.0.0"      },      "io.modelcontextprotocol/clientCapabilities": {}    },    "uri": "file:///project/src/main.rs"  }} `Copy</pre> </details> jsonrpc: "2.0"[Permalink](#readresourcerequest-jsonrpc)  Inherited from [JSONRPCRequest](#jsonrpcrequest).[jsonrpc](#jsonrpcrequest-jsonrpc) id: RequestId[Permalink](#readresourcerequest-id)  Inherited from [JSONRPCRequest](#jsonrpcrequest).[id](#jsonrpcrequest-id) method: "resources/read"[Permalink](#readresourcerequest-method)  Overrides [JSONRPCRequest](#jsonrpcrequest).[method](#jsonrpcrequest-method) params: ReadResourceRequestParams[Permalink](#readresourcerequest-params)  Overrides [JSONRPCRequest](#jsonrpcrequest).[params](#jsonrpcrequest-params)

### `ReadResourceRequestParams`

interface ReadResourceRequestParams \{\
  [\_meta](#readresourcerequestparams-_meta): [RequestMetaObject](#requestmetaobject);\
  [inputResponses](#readresourcerequestparams-inputresponses)?: [InputResponses](#inputresponses);\
  [requestState](#readresourcerequestparams-requeststate)?: string;\
  [uri](#readresourcerequestparams-uri): string;\
}Parameters for a `resources/read` request.  \_meta: RequestMetaObject[Permalink](#readresourcerequestparams-_meta)  Inherited from [InputResponseRequestParams](#inputresponserequestparams).[\_meta](#inputresponserequestparams-_meta) inputResponses?: InputResponses[Permalink](#readresourcerequestparams-inputresponses)  Inherited from [InputResponseRequestParams](#inputresponserequestparams).[inputResponses](#inputresponserequestparams-inputresponses) requestState?: string[Permalink](#readresourcerequestparams-requeststate)  Inherited from [InputResponseRequestParams](#inputresponserequestparams).[requestState](#inputresponserequestparams-requeststate) uri: string[Permalink](#readresourcerequestparams-uri) The URI of the resource. The URI can use any protocol; it is up to the server how to interpret it.  Inherited from ResourceRequestParams.uri

### `ReadResourceResultResponse`

interface ReadResourceResultResponse \{\
  [jsonrpc](#readresourceresultresponse-jsonrpc): "2.0";\
  [id](#readresourceresultresponse-id): [RequestId](#requestid);\
  [result](#readresourceresultresponse-result): [InputRequiredResult](#inputrequiredresult) | [ReadResourceResult](#readresourceresult);\
}A successful response from the server for a [resources/read](#readresourcerequest) request.  <details> <summary>Example: Read resource result response[Permalink](#readresourceresultresponse-example-read-resource-result-response)</summary><pre>`{  "jsonrpc": "2.0",  "id": "read-resource-example",  "result": {    "resultType": "complete",    "contents": [      {        "uri": "file:///project/src/main.rs",        "mimeType": "text/x-rust",        "text": "fn main() {\n    println!(\"Hello world!\");\n}"      }    ]  }} `Copy</pre> </details> <details> <summary>Example: Read resource result response with TTL[Permalink](#readresourceresultresponse-example-read-resource-result-response-with-ttl)</summary><pre>`{  "jsonrpc": "2.0",  "id": "read-resource-with-ttl-example",  "result": {    "resultType": "complete",    "contents": [      {        "uri": "file:///project/src/main.rs",        "mimeType": "text/x-rust",        "text": "fn main() {\n    println!(\"Hello world!\");\n}"      }    ],    "ttlMs": 60000,    "cacheScope": "private"  }} `Copy</pre> </details> jsonrpc: "2.0"[Permalink](#readresourceresultresponse-jsonrpc)  Inherited from [JSONRPCResultResponse](#jsonrpcresultresponse).[jsonrpc](#jsonrpcresultresponse-jsonrpc) id: RequestId[Permalink](#readresourceresultresponse-id)  Inherited from [JSONRPCResultResponse](#jsonrpcresultresponse).[id](#jsonrpcresultresponse-id) result: InputRequiredResult | ReadResourceResult[Permalink](#readresourceresultresponse-result)  Overrides [JSONRPCResultResponse](#jsonrpcresultresponse).[result](#jsonrpcresultresponse-result)
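
Since `result` is a union, a client needs to tell the two shapes apart before reading `contents`. This sketch assumes that an `InputRequiredResult` carries a `resultType` other than `"complete"`; `RawResult`, `ReadOutcome`, and `classifyRead` are hypothetical names.

```typescript
// Hypothetical: the `result` member before it has been classified.
interface RawResult {
  resultType?: string;
  contents?: unknown;
  [key: string]: unknown;
}

type ReadOutcome =
  | { kind: "contents"; contents: unknown[] }
  | { kind: "other"; resultType: string; raw: RawResult };

function classifyRead(result: RawResult): ReadOutcome {
  // An absent resultType is treated as "complete".
  const resultType = result.resultType ?? "complete";
  if (resultType !== "complete") {
    // Assumption: InputRequiredResult lands here; the caller handles it separately.
    return { kind: "other", resultType, raw: result };
  }
  if (!Array.isArray(result.contents)) {
    throw new Error("complete result is missing contents");
  }
  return { kind: "contents", contents: result.contents };
}

const outcome = classifyRead({
  resultType: "complete",
  contents: [{ uri: "file:///project/src/main.rs", text: "fn main() {}" }],
});
```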

### `ReadResourceResult`

interface ReadResourceResult \{\
  [\_meta](#readresourceresult-_meta)?: [ResultMetaObject](#resultmetaobject);\
  [resultType](#readresourceresult-resulttype): string;\
  [ttlMs](#readresourceresult-ttlms): number;\
  [cacheScope](#readresourceresult-cachescope): "public" | "private";\
  [contents](#readresourceresult-contents): ([TextResourceContents](#textresourcecontents) | [BlobResourceContents](#blobresourcecontents))\[];\
  \[key: string]: unknown;\
}The result returned by the server for a [resources/read](#readresourcerequest) request.  <details> <summary>Example: File resource contents[Permalink](#readresourceresult-example-file-resource-contents)</summary><pre>`{  "resultType": "complete",  "contents": [    {      "uri": "file:///project/src/main.rs",      "mimeType": "text/x-rust",      "text": "fn main() {\n    println!(\"Hello world!\");\n}"    }  ],  "ttlMs": 60000,  "cacheScope": "private"} `Copy</pre> </details> \_meta?: ResultMetaObject[Permalink](#readresourceresult-_meta)  Inherited from CacheableResult.\_meta resultType: string[Permalink](#readresourceresult-resulttype) Indicates the type of the result, which allows the client to determine
how to parse the result object. Servers implementing this protocol version MUST include this field.
For backward compatibility, when a client receives a result from a
server implementing an earlier protocol version (which does not include `resultType`), the client MUST treat the absent field as `"complete"`.  Inherited from CacheableResult.resultType ttlMs: number[Permalink](#readresourceresult-ttlms) A hint from the server indicating how long (in milliseconds) the
client MAY cache this response before re-fetching. Semantics are
analogous to HTTP Cache-Control max-age. <ul> <li>If 0, The response SHOULD be considered immediately stale,
The client MAY re-fetch every time the result is needed.</li> <li>If positive, the client SHOULD consider the result fresh for this many
milliseconds after receiving the response.</li> </ul>  Inherited from CacheableResult.ttlMs cacheScope: "public" | "private"[Permalink](#readresourceresult-cachescope) Indicates the intended scope of the cached response, analogous to HTTP `Cache-Control: public` vs `Cache-Control: private`. <ul> <li>`"public"`: The response does not contain user-specific data. Any
client or intermediary (e.g., shared gateway, caching proxy) MAY cache
the response and serve it across authorization contexts.</li> <li>`"private"`: The response MAY be cached and reused only within the
same authorization context. Caches MUST NOT be shared across
authorization contexts (e.g., a different access token requires a
different cache).</li> </ul>  Inherited from CacheableResult.cacheScope contents: (TextResourceContents | BlobResourceContents)\[][Permalink](#readresourceresult-contents)&#x20;
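
Each entry in `contents` is either text or binary, so a client may want to normalize both to bytes. This sketch assumes that `BlobResourceContents` stores base64 data in a field named `blob` and that text is encoded as UTF-8; `toBytes` and the `.bin` URI are hypothetical.

```typescript
// Simplified content types. Assumption: `blob` holds base64-encoded data.
interface TextResourceContents {
  uri: string;
  mimeType?: string;
  text: string;
}
interface BlobResourceContents {
  uri: string;
  mimeType?: string;
  blob: string;
}

// Hypothetical helper: the presence of `text` distinguishes the two variants.
function toBytes(item: TextResourceContents | BlobResourceContents): Uint8Array {
  if ("text" in item) {
    return new TextEncoder().encode(item.text); // UTF-8
  }
  // atob yields one character per decoded byte.
  return Uint8Array.from(atob(item.blob), (ch) => ch.charCodeAt(0));
}

// Hypothetical URI; "aGk=" is base64 for "hi".
const blobBytes = toBytes({ uri: "file:///project/hi.bin", blob: "aGk=" }); // bytes 104, 105
```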

## `resources/templates/list`

### `ListResourceTemplatesRequest`

interface ListResourceTemplatesRequest \{\
  [jsonrpc](#listresourcetemplatesrequest-jsonrpc): "2.0";\
  [id](#listresourcetemplatesrequest-id): [RequestId](#requestid);\
  [params](#listresourcetemplatesrequest-params): [PaginatedRequestParams](#paginatedrequestparams);\
  [method](#listresourcetemplatesrequest-method): "resources/templates/list";\
}Sent from the client to request a list of resource templates the server has.  <details> <summary>Example: List resource templates request[Permalink](#listresourcetemplatesrequest-example-list-resource-templates-request)</summary><pre>`{  "jsonrpc": "2.0",  "id": "list-resource-templates-example",  "method": "resources/templates/list",  "params": {    "_meta": {      "io.modelcontextprotocol/protocolVersion": "2026-07-28",      "io.modelcontextprotocol/clientInfo": {        "name": "ExampleClient",        "version": "1.0.0"      },      "io.modelcontextprotocol/clientCapabilities": {}    }  }} `Copy</pre> </details> jsonrpc: "2.0"[Permalink](#listresourcetemplatesrequest-jsonrpc)  Inherited from PaginatedRequest.jsonrpc id: RequestId[Permalink](#listresourcetemplatesrequest-id)  Inherited from PaginatedRequest.id params: PaginatedRequestParams[Permalink](#listresourcetemplatesrequest-params)  Inherited from PaginatedRequest.params method: "resources/templates/list"[Permalink](#listresourcetemplatesrequest-method)  Overrides PaginatedRequest.method

### `ListResourceTemplatesResultResponse`

interface ListResourceTemplatesResultResponse \{\
  [jsonrpc](#listresourcetemplatesresultresponse-jsonrpc): "2.0";\
  [id](#listresourcetemplatesresultresponse-id): [RequestId](#requestid);\
  [result](#listresourcetemplatesresultresponse-result): [ListResourceTemplatesResult](#listresourcetemplatesresult);\
}A successful response from the server for a [resources/templates/list](#listresourcetemplatesrequest) request.  <details> <summary>Example: List resource templates result response[Permalink](#listresourcetemplatesresultresponse-example-list-resource-templates-result-response)</summary><pre>`{  "jsonrpc": "2.0",  "id": "list-resource-templates-example",  "result": {    "resultType": "complete",    "resourceTemplates": [      {        "uriTemplate": "file:///{path}",        "name": "Project Files",        "title": "Project Files",        "description": "Access files in the project directory",        "mimeType": "application/octet-stream",        "icons": [          {            "src": "https://example.com/folder-icon.png",            "mimeType": "image/png",            "sizes": ["48x48"]          }        ]      }    ],    "ttlMs": 3600000,    "cacheScope": "public"  }} `Copy</pre> </details> jsonrpc: "2.0"[Permalink](#listresourcetemplatesresultresponse-jsonrpc)  Inherited from [JSONRPCResultResponse](#jsonrpcresultresponse).[jsonrpc](#jsonrpcresultresponse-jsonrpc) id: RequestId[Permalink](#listresourcetemplatesresultresponse-id)  Inherited from [JSONRPCResultResponse](#jsonrpcresultresponse).[id](#jsonrpcresultresponse-id) result: ListResourceTemplatesResult[Permalink](#listresourcetemplatesresultresponse-result)  Overrides [JSONRPCResultResponse](#jsonrpcresultresponse).[result](#jsonrpcresultresponse-result)

### `ListResourceTemplatesResult`

interface ListResourceTemplatesResult \{\
  [\_meta](#listresourcetemplatesresult-_meta)?: [ResultMetaObject](#resultmetaobject);\
  [resultType](#listresourcetemplatesresult-resulttype): string;\
  [nextCursor](#listresourcetemplatesresult-nextcursor)?: string;\
  [ttlMs](#listresourcetemplatesresult-ttlms): number;\
  [cacheScope](#listresourcetemplatesresult-cachescope): "public" | "private";\
  [resourceTemplates](#listresourcetemplatesresult-resourcetemplates): [ResourceTemplate](#resourcetemplate)\[];\
  \[key: string]: unknown;\
}The result returned by the server for a [resources/templates/list](#listresourcetemplatesrequest) request.  <details> <summary>Example: Resource templates list with cursor and TTL[Permalink](#listresourcetemplatesresult-example-resource-templates-list-with-cursor-and-ttl)</summary><pre>`{  "resultType": "complete",  "resourceTemplates": [    {      "uriTemplate": "file:///{path}",      "name": "Project Files",      "title": "📁 Project Files",      "description": "Access files in the project directory",      "mimeType": "application/octet-stream",      "icons": [        {          "src": "https://example.com/folder-icon.png",          "mimeType": "image/png",          "sizes": ["48x48"]        }      ]    }  ],  "nextCursor": "next-page-cursor",  "ttlMs": 3600000,  "cacheScope": "public"} `Copy</pre> </details> \_meta?: ResultMetaObject[Permalink](#listresourcetemplatesresult-_meta)  Inherited from PaginatedResult.\_meta resultType: string[Permalink](#listresourcetemplatesresult-resulttype) Indicates the type of the result, which allows the client to determine
how to parse the result object. Servers implementing this protocol version MUST include this field.
For backward compatibility, when a client receives a result from a
server implementing an earlier protocol version (which does not include `resultType`), the client MUST treat the absent field as `"complete"`.  Inherited from PaginatedResult.resultType nextCursor?: string[Permalink](#listresourcetemplatesresult-nextcursor) An opaque token representing the pagination position after the last returned result.
If present, there may be more results available.  Inherited from PaginatedResult.nextCursor ttlMs: number[Permalink](#listresourcetemplatesresult-ttlms) A hint from the server indicating how long (in milliseconds) the
client MAY cache this response before re-fetching. Semantics are
analogous to HTTP Cache-Control max-age. <ul> <li>If 0, The response SHOULD be considered immediately stale,
The client MAY re-fetch every time the result is needed.</li> <li>If positive, the client SHOULD consider the result fresh for this many
milliseconds after receiving the response.</li> </ul>  Inherited from CacheableResult.ttlMs cacheScope: "public" | "private"[Permalink](#listresourcetemplatesresult-cachescope) Indicates the intended scope of the cached response, analogous to HTTP `Cache-Control: public` vs `Cache-Control: private`. <ul> <li>`"public"`: The response does not contain user-specific data. Any
client or intermediary (e.g., shared gateway, caching proxy) MAY cache
the response and serve it across authorization contexts.</li> <li>`"private"`: The response MAY be cached and reused only within the
same authorization context. Caches MUST NOT be shared across
authorization contexts (e.g., a different access token requires a
different cache).</li> </ul>  Inherited from CacheableResult.cacheScope resourceTemplates: ResourceTemplate\[][Permalink](#listresourcetemplatesresult-resourcetemplates)&#x20;
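
The `ttlMs` and `cacheScope` rules can be combined in one small cache, sketched below. `ResultCache` is hypothetical, and the sketch assumes the caller supplies a string identifying the authorization context, a string identifying the request, and the current time in milliseconds.

```typescript
interface Cacheable {
  ttlMs: number;
  cacheScope: "public" | "private";
}

// Hypothetical cache. `authContext` and `requestKey` are assumed caller-defined strings.
class ResultCache<T extends Cacheable> {
  private entries = new Map<string, { value: T; expiresAt: number }>();

  // A null partition holds public entries; private entries are partitioned per context.
  private key(partition: string | null, requestKey: string): string {
    return JSON.stringify([partition, requestKey]);
  }

  put(authContext: string, requestKey: string, value: T, receivedAt: number): void {
    if (value.ttlMs <= 0) return; // immediately stale, so nothing is stored
    const partition = value.cacheScope === "public" ? null : authContext;
    this.entries.set(this.key(partition, requestKey), {
      value,
      expiresAt: receivedAt + value.ttlMs,
    });
  }

  get(authContext: string, requestKey: string, now: number): T | undefined {
    // Check the caller's private partition first, then the shared one.
    for (const partition of [authContext, null]) {
      const entry = this.entries.get(this.key(partition, requestKey));
      if (entry !== undefined && now < entry.expiresAt) return entry.value;
    }
    return undefined;
  }
}

const resultCache = new ResultCache<Cacheable>();
resultCache.put("token-a", "resources/templates/list", { ttlMs: 3600000, cacheScope: "public" }, 0);
resultCache.put("token-a", "resources/list", { ttlMs: 600000, cacheScope: "private" }, 0);
```

With these entries, a second context can reuse the public template list but never sees the private resource list.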

### `ResourceTemplate`

interface ResourceTemplate \{\
  [icons](#resourcetemplate-icons)?: [Icon](#icon)\[];\
  [name](#resourcetemplate-name): string;\
  [title](#resourcetemplate-title)?: string;\
  [uriTemplate](#resourcetemplate-uritemplate): string;\
  [description](#resourcetemplate-description)?: string;\
  [mimeType](#resourcetemplate-mimetype)?: string;\
  [annotations](#resourcetemplate-annotations)?: [Annotations](#annotations);\
  [\_meta](#resourcetemplate-_meta)?: [MetaObject](#metaobject);\
}A template description for resources available on the server.  icons?: Icon\[][Permalink](#resourcetemplate-icons) Optional set of sized icons that the client can display in a user interface. Clients that support rendering icons MUST support at least the following MIME types: <ul> <li>`image/png` - PNG images (safe, universal compatibility)</li> <li>`image/jpeg` (and `image/jpg`) - JPEG images (safe, universal compatibility)</li> </ul> Clients that support rendering icons SHOULD also support: <ul> <li>`image/svg+xml` - SVG images (scalable but requires security precautions)</li> <li>`image/webp` - WebP images (modern, efficient format)</li> </ul>  Inherited from Icons.icons name: string[Permalink](#resourcetemplate-name) Intended for programmatic or logical use, but used as a display name in past specs or fallback (if title isn't present).  Inherited from BaseMetadata.name title?: string[Permalink](#resourcetemplate-title) Intended for UI and end-user contexts — optimized to be human-readable and easily understood,
even by those unfamiliar with domain-specific terminology. If not provided, the name should be used for display (except for [Tool](#tool),
where `annotations.title` should be given precedence over using `name`,
if present).  Inherited from BaseMetadata.title uriTemplate: string[Permalink](#resourcetemplate-uritemplate) A URI template (according to RFC 6570) that can be used to construct resource URIs.  description?: string[Permalink](#resourcetemplate-description) A description of what this template is for. This can be used by clients to improve the LLM's understanding of available resources. It can be thought of like a "hint" to the model.  mimeType?: string[Permalink](#resourcetemplate-mimetype) The MIME type for all resources that match this template. This should only be included if all resources matching this template have the same type.  annotations?: Annotations[Permalink](#resourcetemplate-annotations) Optional annotations for the client.  \_meta?: MetaObject[Permalink](#resourcetemplate-_meta)&#x20;
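
As a rough illustration, a client could turn a template into a concrete URI and pick a display label as follows. This sketch covers only RFC 6570 Level 1 (simple `{var}` expansion) with plain variable names; the helper names and the sample template are hypothetical, and a real client would likely use a full RFC 6570 library.

```typescript
// Subset of ResourceTemplate used in this sketch.
interface TemplateInfo {
  name: string;
  title?: string;
  uriTemplate: string;
}

// Simple expansion leaves only unreserved characters unencoded.
// encodeURIComponent skips ! ' ( ) *, so those are encoded here.
function encodeUnreserved(value: string): string {
  return encodeURIComponent(value).replace(
    /[!'()*]/g,
    (c) => "%" + c.charCodeAt(0).toString(16).toUpperCase(),
  );
}

// Hypothetical helper: Level 1 expansion only; other expressions are rejected.
function expandLevel1(template: string, vars: Record<string, string | undefined>): string {
  return template.replace(/\{([^}]*)\}/g, (_match: string, varName: string) => {
    if (!/^\w+$/.test(varName)) throw new Error(`Unsupported expression: {${varName}}`);
    return encodeUnreserved(vars[varName] ?? ""); // Undefined variables expand to "".
  });
}

// Falls back to `name` when `title` is absent.
function displayName(template: TemplateInfo): string {
  return template.title ?? template.name;
}

// Hypothetical template.
const logs: TemplateInfo = { name: "daily_log", uriTemplate: "file:///logs/{date}.log" };
console.log(expandLevel1(logs.uriTemplate, { date: "2026-07-28" })); // file:///logs/2026-07-28.log
console.log(displayName(logs)); // daily_log
```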

## `roots/list`

### `ListRootsRequest`

interface ListRootsRequest \{\
  [method](#listrootsrequest-method): "roots/list";\
  [params](#listrootsrequest-params)?: \{ \_meta?: [MetaObject](#metaobject) };\
}Sent from the server to request a list of root URIs from the client. Roots allow
servers to ask for specific directories or files to operate on. A common example
for roots is providing a set of repositories or directories a server should operate
on. This request is typically used when the server needs to understand the file system
structure or access specific locations that the client has permission to read from.  <details> <summary>Example: List roots request[Permalink](#listrootsrequest-example-list-roots-request)</summary><pre>`{  "id": "list-roots-example",  "method": "roots/list"} `Copy</pre> </details>  DeprecatedDeprecated as of protocol version 2026-07-28 (SEP-2577).
Remains in the specification for at least twelve months; see the
deprecated features registry.  method: "roots/list"[Permalink](#listrootsrequest-method)  params?: \{ \_meta?: MetaObject }[Permalink](#listrootsrequest-params)&#x20;

### `ListRootsResult`

interface ListRootsResult \{\
  [roots](#listrootsresult-roots): [Root](#root)\[];\
}The result returned by the client for a [roots/list](#listrootsrequest) request.
This result contains an array of [Root](#root) objects, each representing a root directory
or file that the server can operate on.  <details> <summary>Example: Single root directory[Permalink](#listrootsresult-example-single-root-directory)</summary><pre>`{  "roots": [    {      "uri": "file:///home/user/projects/myproject",      "name": "My Project"    }  ]} `Copy</pre> </details> <details> <summary>Example: Multiple root directories[Permalink](#listrootsresult-example-multiple-root-directories)</summary><pre>`{  "roots": [    {      "uri": "file:///home/user/repos/frontend",      "name": "Frontend Repository"    },    {      "uri": "file:///home/user/repos/backend",      "name": "Backend Repository"    }  ]} `Copy</pre> </details>  DeprecatedDeprecated as of protocol version 2026-07-28 (SEP-2577).
Remains in the specification for at least twelve months; see the
deprecated features registry.  roots: Root\[][Permalink](#listrootsresult-roots)&#x20;

### `Root`

interface Root \{\
  [uri](#root-uri): string;\
  [name](#root-name)?: string;\
  [\_meta](#root-_meta)?: [MetaObject](#metaobject);\
}Represents a root directory or file that the server can operate on.  <details> <summary>Example: Project directory root[Permalink](#root-example-project-directory-root)</summary><pre>`{  "uri": "file:///home/user/projects/myproject",  "name": "My Project"} `Copy</pre> </details>  DeprecatedDeprecated as of protocol version 2026-07-28 (SEP-2577).
Remains in the specification for at least twelve months; see the
deprecated features registry.  uri: string[Permalink](#root-uri) The URI identifying the root. This *must* start with `file://` for now.
This restriction may be relaxed in future versions of the protocol to allow
other URI schemes.  name?: string[Permalink](#root-name) An optional name for the root. This can be used to provide a human-readable
identifier for the root, which may be useful for display purposes or for
referencing the root in other parts of the application.  \_meta?: MetaObject[Permalink](#root-_meta)&#x20;
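
One way a server might use a root is to check whether a file URI falls under it. The `isInsideRoot` helper below is hypothetical and the containment rule is an assumption; the schema itself only requires the `file://` prefix.

```typescript
// Subset of Root used in this sketch.
interface RootInfo {
  uri: string;
  name?: string;
}

// Hypothetical helper: a purely lexical containment check.
function isInsideRoot(root: RootInfo, candidate: string): boolean {
  if (!root.uri.startsWith("file://")) {
    throw new Error(`Root URI must start with file://, got ${root.uri}`);
  }
  // URL parsing resolves "." and ".." path segments.
  const base = new URL(root.uri);
  const target = new URL(candidate);
  if (target.protocol !== "file:" || target.host !== base.host) return false;
  // Reject encoded separators, which could hide traversal until decoded.
  if (/%2f|%5c/i.test(target.pathname)) return false;
  // The trailing slash stops "/myproject" from matching "/myproject-old".
  const prefix = base.pathname.endsWith("/") ? base.pathname : base.pathname + "/";
  return target.pathname === base.pathname || target.pathname.startsWith(prefix);
}

const project: RootInfo = { uri: "file:///home/user/projects/myproject" };
console.log(isInsideRoot(project, "file:///home/user/projects/myproject/src/a.ts")); // true
console.log(isInsideRoot(project, "file:///home/user/projects/myproject/../other")); // false
```

The check does not follow symbolic links, so real access control would also need to resolve paths on the file system.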

## `sampling/createMessage`

### `CreateMessageRequest`

interface CreateMessageRequest \{\
  [method](#createmessagerequest-method): "sampling/createMessage";\
  [params](#createmessagerequest-params): [CreateMessageRequestParams](#createmessagerequestparams);\
}A request from the server to sample an LLM via the client. The client has full discretion over which model to select. The client should also inform the user before beginning sampling, to allow them to inspect the request (human in the loop) and decide whether to approve it.  <details> <summary>Example: Sampling request[Permalink](#createmessagerequest-example-sampling-request)</summary><pre>`{  "method": "sampling/createMessage",  "params": {    "messages": [      {        "role": "user",        "content": {          "type": "text",          "text": "What is the capital of France?"        }      }    ],    "modelPreferences": {      "hints": [        {          "name": "claude-3-sonnet"        }      ],      "intelligencePriority": 0.8,      "speedPriority": 0.5    },    "systemPrompt": "You are a helpful assistant.",    "maxTokens": 100  }} `Copy</pre> </details>  DeprecatedDeprecated as of protocol version 2026-07-28 (SEP-2577).
Remains in the specification for at least twelve months; see the
deprecated features registry.  method: "sampling/createMessage"[Permalink](#createmessagerequest-method)  params: CreateMessageRequestParams[Permalink](#createmessagerequest-params)&#x20;

### `CreateMessageRequestParams`

interface CreateMessageRequestParams \{\
  [messages](#createmessagerequestparams-messages): [SamplingMessage](#samplingmessage)\[];\
  [modelPreferences](#createmessagerequestparams-modelpreferences)?: [ModelPreferences](#modelpreferences);\
  [systemPrompt](#createmessagerequestparams-systemprompt)?: string;\
  [includeContext](#createmessagerequestparams-includecontext)?: "none" | "thisServer" | "allServers";\
  [temperature](#createmessagerequestparams-temperature)?: number;\
  [maxTokens](#createmessagerequestparams-maxtokens): number;\
  [stopSequences](#createmessagerequestparams-stopsequences)?: string\[];\
  [metadata](#createmessagerequestparams-metadata)?: [JSONObject](#jsonobject);\
  [tools](#createmessagerequestparams-tools)?: [Tool](#tool)\[];\
  [toolChoice](#createmessagerequestparams-toolchoice)?: [ToolChoice](#toolchoice);\
}Parameters for a `sampling/createMessage` request.  <details> <summary>Example: Basic request[Permalink](#createmessagerequestparams-example-basic-request)</summary><pre>`{  "messages": [    {      "role": "user",      "content": {        "type": "text",        "text": "What is the capital of France?"      }    }  ],  "modelPreferences": {    "hints": [      {        "name": "claude-3-sonnet"      }    ],    "intelligencePriority": 0.8,    "speedPriority": 0.5  },  "systemPrompt": "You are a helpful assistant.",  "maxTokens": 100} `Copy</pre> </details> <details> <summary>Example: Request with tools[Permalink](#createmessagerequestparams-example-request-with-tools)</summary><pre>`{  "messages": [    {      "role": "user",      "content": {        "type": "text",        "text": "What's the weather like in Paris and London?"      }    }  ],  "tools": [    {      "name": "get_weather",      "description": "Get current weather for a city",      "inputSchema": {        "type": "object",        "properties": {          "city": {            "type": "string",            "description": "City name"          }        },        "required": ["city"]      }    }  ],  "toolChoice": {    "mode": "auto"  },  "maxTokens": 1000} `Copy</pre> </details> <details> <summary>Example: Follow-up request with tool results[Permalink](#createmessagerequestparams-example-follow-up-request-with-tool-results)</summary><pre>`{  "messages": [    {      "role": "user",      "content": {        "type": "text",        "text": "What's the weather like in Paris and London?"      
}    },    {      "role": "assistant",      "content": [        {          "type": "tool_use",          "id": "call_abc123",          "name": "get_weather",          "input": { "city": "Paris" }        },        {          "type": "tool_use",          "id": "call_def456",          "name": "get_weather",          "input": { "city": "London" }        }      ]    },    {      "role": "user",      "content": [        {          "type": "tool_result",          "toolUseId": "call_abc123",          "content": [            {              "type": "text",              "text": "Weather in Paris: 18°C, partly cloudy"            }          ]        },        {          "type": "tool_result",          "toolUseId": "call_def456",          "content": [            {              "type": "text",              "text": "Weather in London: 15°C, rainy"            }          ]        }      ]    }  ],  "tools": [    {      "name": "get_weather",      "description": "Get current weather for a city",      "inputSchema": {        "type": "object",        "properties": {          "city": { "type": "string" }        },        "required": ["city"]      }    }  ],  "maxTokens": 1000} `Copy</pre> </details>  DeprecatedDeprecated as of protocol version 2026-07-28 (SEP-2577).
Remains in the specification for at least twelve months; see the
deprecated features registry.  messages: SamplingMessage\[][Permalink](#createmessagerequestparams-messages)  modelPreferences?: ModelPreferences[Permalink](#createmessagerequestparams-modelpreferences) The server's preferences for which model to select. The client MAY ignore these preferences.  systemPrompt?: string[Permalink](#createmessagerequestparams-systemprompt) An optional system prompt the server wants to use for sampling. The client MAY modify or omit this prompt.  includeContext?: "none" | "thisServer" | "allServers"[Permalink](#createmessagerequestparams-includecontext) A request to include context from one or more MCP servers (including the caller), to be attached to the prompt.
The client MAY ignore this request. Default is `"none"`. The values `"thisServer"` and `"allServers"` are deprecated (SEP-2596): servers SHOULD
omit this field or use `"none"`, and SHOULD only use the deprecated values if the client declares [ClientCapabilities.sampling.context](#clientcapabilities-sampling).    DeprecatedThe `"thisServer"` and `"allServers"` values are deprecated as of protocol version 2025-11-25
(SEP-2596) and will be removed no later than the Sampling feature itself (SEP-2577). Omit this field or use `"none"`.  temperature?: number[Permalink](#createmessagerequestparams-temperature)  maxTokens: number[Permalink](#createmessagerequestparams-maxtokens) The requested maximum number of tokens to sample (to prevent runaway completions). The client MAY choose to sample fewer tokens than the requested maximum.  stopSequences?: string\[][Permalink](#createmessagerequestparams-stopsequences)  metadata?: JSONObject[Permalink](#createmessagerequestparams-metadata) Optional metadata to pass through to the LLM provider. The format of this metadata is provider-specific.  tools?: Tool\[][Permalink](#createmessagerequestparams-tools) Tools that the model may use during generation.
The client MUST return an error if this field is provided but [ClientCapabilities.sampling.tools](#clientcapabilities-sampling) is not declared.  toolChoice?: ToolChoice[Permalink](#createmessagerequestparams-toolchoice) Controls how the model uses tools.
The client MUST return an error if this field is provided but [ClientCapabilities.sampling.tools](#clientcapabilities-sampling) is not declared.
Default is `{ mode: "auto" }`.&#x20;
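
The capability checks and defaults above can be sketched as a client-side preparation step. The `prepareSampling` function and `clientTokenLimit` parameter are hypothetical, and ignoring `includeContext` when `sampling.context` is undeclared is one permitted policy, not a requirement.

```typescript
type ContextMode = "none" | "thisServer" | "allServers";
type ChoiceMode = "none" | "required" | "auto";

// Mirrors ClientCapabilities.sampling.
interface SamplingCapability {
  context?: object;
  tools?: object;
}

// Subset of CreateMessageRequestParams used in this sketch.
interface SamplingParamsSubset {
  includeContext?: ContextMode;
  maxTokens: number;
  tools?: unknown[];
  toolChoice?: { mode?: ChoiceMode };
}

// Hypothetical helper; clientTokenLimit is an assumed local setting.
function prepareSampling(
  params: SamplingParamsSubset,
  caps: SamplingCapability,
  clientTokenLimit: number,
): { includeContext: ContextMode; maxTokens: number; toolMode: ChoiceMode } {
  const usesTools = params.tools !== undefined || params.toolChoice !== undefined;
  if (usesTools && caps.tools === undefined) {
    // A real client would report this as an error to the server.
    throw new Error("tools/toolChoice provided but sampling.tools is not declared");
  }
  return {
    // Assumed policy: ignore the request unless sampling.context was declared.
    includeContext: caps.context === undefined ? "none" : (params.includeContext ?? "none"),
    // The client may sample fewer tokens than requested.
    maxTokens: Math.min(params.maxTokens, clientTokenLimit),
    toolMode: params.toolChoice?.mode ?? "auto",
  };
}
```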

### `CreateMessageResult`

interface CreateMessageResult \{\
  [model](#createmessageresult-model): string;\
  [stopReason](#createmessageresult-stopreason)?: string;\
  [role](#createmessageresult-role): [Role](#role);\
  [content](#createmessageresult-content): [SamplingMessageContentBlock](#samplingmessagecontentblock) | [SamplingMessageContentBlock](#samplingmessagecontentblock)\[];\
  [\_meta](#createmessageresult-_meta)?: [MetaObject](#metaobject);\
}The result returned by the client for a [sampling/createMessage](#createmessagerequest) request.
The client should inform the user before returning the sampled message, to allow them
to inspect the response (human in the loop) and decide whether to allow the server to see it.  <details> <summary>Example: Text response[Permalink](#createmessageresult-example-text-response)</summary><pre>`{  "role": "assistant",  "content": {    "type": "text",    "text": "The capital of France is Paris."  },  "model": "claude-3-sonnet-20240307",  "stopReason": "endTurn"} `Copy</pre> </details> <details> <summary>Example: Tool use response[Permalink](#createmessageresult-example-tool-use-response)</summary><pre>`{  "role": "assistant",  "content": [    {      "type": "tool_use",      "id": "call_abc123",      "name": "get_weather",      "input": {        "city": "Paris"      }    },    {      "type": "tool_use",      "id": "call_def456",      "name": "get_weather",      "input": {        "city": "London"      }    }  ],  "model": "claude-3-sonnet-20240307",  "stopReason": "toolUse"} `Copy</pre> </details> <details> <summary>Example: Final response after tool use[Permalink](#createmessageresult-example-final-response-after-tool-use)</summary><pre>`{  "role": "assistant",  "content": {    "type": "text",    "text": "Based on the current weather data:\n\n- **Paris**: 18°C and partly cloudy - quite pleasant!\n- **London**: 15°C and rainy - you'll want an umbrella.\n\nParis has slightly warmer and drier conditions today."  },  "model": "claude-3-sonnet-20240307",  "stopReason": "endTurn"} `Copy</pre> </details>  DeprecatedDeprecated as of protocol version 2026-07-28 (SEP-2577).
Remains in the specification for at least twelve months; see the
deprecated features registry.  model: string[Permalink](#createmessageresult-model) The name of the model that generated the message.  stopReason?: string[Permalink](#createmessageresult-stopreason) The reason why sampling stopped, if known. Standard values: <ul> <li>`"endTurn"`: Natural end of the assistant's turn</li> <li>`"stopSequence"`: A stop sequence was encountered</li> <li>`"maxTokens"`: Maximum token limit was reached</li> <li>`"toolUse"`: The model wants to use one or more tools</li> </ul> This field is an open string to allow for provider-specific stop reasons.  role: Role[Permalink](#createmessageresult-role)  Inherited from [SamplingMessage](#samplingmessage).[role](#samplingmessage-role) content: SamplingMessageContentBlock | SamplingMessageContentBlock\[][Permalink](#createmessageresult-content)  Inherited from [SamplingMessage](#samplingmessage).[content](#samplingmessage-content) \_meta?: MetaObject[Permalink](#createmessageresult-_meta)  Inherited from [SamplingMessage](#samplingmessage).[\_meta](#samplingmessage-_meta)
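
Because `content` may be a single block or an array, and `stopReason` is optional and open-ended, a server consuming this result needs to handle both. A small sketch follows; the `toBlocks` and `nextStep` helpers, the `NextStep` labels, and the fallback for unknown reasons are assumptions.

```typescript
// Only two of the content block types are modeled here.
type SampledBlock =
  | { type: "text"; text: string }
  | { type: "tool_use"; id: string; name: string; input: Record<string, unknown> };

// Subset of CreateMessageResult used in this sketch.
interface SamplingResultSubset {
  model: string;
  stopReason?: string;
  content: SampledBlock | SampledBlock[];
}

// Hypothetical labels for what the server does next.
type NextStep = "runTools" | "truncated" | "done" | "unknown";

// Normalizes the single-or-array `content` field to an array.
function toBlocks(content: SampledBlock | SampledBlock[]): SampledBlock[] {
  return Array.isArray(content) ? content : [content];
}

function nextStep(result: SamplingResultSubset): NextStep {
  switch (result.stopReason) {
    case "toolUse":
      return "runTools";
    case "maxTokens":
      return "truncated";
    case "endTurn":
    case "stopSequence":
      return "done";
    default:
      // Assumed fallback for missing or provider-specific reasons: inspect the content.
      return toBlocks(result.content).some((b) => b.type === "tool_use") ? "runTools" : "unknown";
  }
}
```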

### `ModelHint`

interface ModelHint \{\
  [name](#modelhint-name)?: string;\
}Hints to use for model selection. Keys not declared here are currently left unspecified by the spec and are up
to the client to interpret.   DeprecatedDeprecated as of protocol version 2026-07-28 (SEP-2577).
Remains in the specification for at least twelve months; see the
deprecated features registry.  name?: string[Permalink](#modelhint-name) A hint for a model name. The client SHOULD treat this as a substring of a model name; for example: <ul> <li>`claude-3-5-sonnet` should match `claude-3-5-sonnet-20241022`</li> <li>`sonnet` should match `claude-3-5-sonnet-20241022`, `claude-3-sonnet-20240229`, etc.</li> <li>`claude` should match any Claude model</li> </ul> The client MAY also map the string to a different provider's model name or a different model family, as long as it fills a similar niche; for example: <ul> <li>`gemini-1.5-flash` could match `claude-3-haiku-20240307`</li> </ul>&#x20;
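
A minimal sketch of this matching, using the model names listed above. The function name, the alias table, and the choice to try aliases only after substring matching fails are assumptions.

```typescript
// Hypothetical helper: returns every available model that satisfies one hint.
function modelsMatchingHint(
  hint: { name?: string },
  available: string[],
  aliases: Map<string, string> = new Map(), // Assumed client-defined mapping.
): string[] {
  const wanted = hint.name;
  if (wanted === undefined) return [];
  // First treat the hint as a substring of a model name.
  const direct = available.filter((model) => model.includes(wanted));
  if (direct.length > 0) return direct;
  // Otherwise fall back to a model that fills a similar niche.
  const alias = aliases.get(wanted);
  return alias === undefined ? [] : available.filter((model) => model.includes(alias));
}

const availableModels = [
  "claude-3-5-sonnet-20241022",
  "claude-3-sonnet-20240229",
  "claude-3-haiku-20240307",
];
const niche = new Map([["gemini-1.5-flash", "claude-3-haiku-20240307"]]);

console.log(modelsMatchingHint({ name: "sonnet" }, availableModels).length); // 2
console.log(modelsMatchingHint({ name: "gemini-1.5-flash" }, availableModels, niche)[0]); // claude-3-haiku-20240307
```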

### `ModelPreferences`

interface ModelPreferences \{\
  [hints](#modelpreferences-hints)?: [ModelHint](#modelhint)\[];\
  [costPriority](#modelpreferences-costpriority)?: number;\
  [speedPriority](#modelpreferences-speedpriority)?: number;\
  [intelligencePriority](#modelpreferences-intelligencepriority)?: number;\
}The server's preferences for model selection, requested of the client during sampling. Because LLMs can vary along multiple dimensions, choosing the "best" model is
rarely straightforward.  Different models excel in different areas—some are
faster but less capable, others are more capable but more expensive, and so
on. This interface allows servers to express their priorities across multiple
dimensions to help clients make an appropriate selection for their use case. These preferences are always advisory. The client MAY ignore them. It is also
up to the client to decide how to interpret these preferences and how to
balance them against other considerations.  <details> <summary>Example: With hints and priorities[Permalink](#modelpreferences-example-with-hints-and-priorities)</summary><pre>`{  "hints": [    { "name": "claude-3-sonnet" },    { "name": "claude" }  ],  "costPriority": 0.3,  "speedPriority": 0.8,  "intelligencePriority": 0.5} `Copy</pre> </details>  DeprecatedDeprecated as of protocol version 2026-07-28 (SEP-2577).
Remains in the specification for at least twelve months; see the
deprecated features registry.  hints?: ModelHint\[][Permalink](#modelpreferences-hints) Optional hints to use for model selection. If multiple hints are specified, the client MUST evaluate them in order
(such that the first match is taken). The client SHOULD prioritize these hints over the numeric priorities, but
MAY still use the priorities to select from ambiguous matches.  costPriority?: number[Permalink](#modelpreferences-costpriority) How much to prioritize cost when selecting a model. A value of 0 means cost
is not important, while a value of 1 means cost is the most important
factor.  speedPriority?: number[Permalink](#modelpreferences-speedpriority) How much to prioritize sampling speed (latency) when selecting a model. A
value of 0 means speed is not important, while a value of 1 means speed is
the most important factor.  intelligencePriority?: number[Permalink](#modelpreferences-intelligencepriority) How much to prioritize intelligence and capabilities when selecting a
model. A value of 0 means intelligence is not important, while a value of 1
means intelligence is the most important factor.&#x20;
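
One possible reading of these rules: take the first hint that matches anything, then break ties with the numeric priorities. The weighted sum, the per-model ratings, treating a missing priority as 0, and the model IDs are all assumptions, since the schema leaves interpretation to the client.

```typescript
interface Preferences {
  hints?: { name?: string }[];
  costPriority?: number;
  speedPriority?: number;
  intelligencePriority?: number;
}

// Hypothetical client-side ratings in [0, 1]; higher is better.
interface Candidate {
  id: string;
  cheapness: number;
  speed: number;
  intelligence: number;
}

function selectModel(prefs: Preferences, models: Candidate[]): Candidate | undefined {
  // Hints are evaluated in order; the first one with a match narrows the pool.
  let pool = models;
  for (const hint of prefs.hints ?? []) {
    const wanted = hint.name;
    if (wanted === undefined) continue;
    const matches = models.filter((m) => m.id.includes(wanted));
    if (matches.length > 0) {
      pool = matches;
      break;
    }
  }
  // Assumed scoring: a weighted sum of the priorities.
  const score = (m: Candidate): number =>
    (prefs.costPriority ?? 0) * m.cheapness +
    (prefs.speedPriority ?? 0) * m.speed +
    (prefs.intelligencePriority ?? 0) * m.intelligence;
  return pool.reduce<Candidate | undefined>(
    (best, m) => (best === undefined || score(m) > score(best) ? m : best),
    undefined,
  );
}

// Hypothetical models and ratings.
const catalog: Candidate[] = [
  { id: "acme-large", cheapness: 0.2, speed: 0.3, intelligence: 0.9 },
  { id: "acme-small", cheapness: 0.9, speed: 0.9, intelligence: 0.4 },
  { id: "other-fast", cheapness: 1.0, speed: 1.0, intelligence: 0.5 },
];
console.log(selectModel({ hints: [{ name: "acme" }], speedPriority: 1 }, catalog)?.id); // acme-small
```

Here `other-fast` has the best speed rating, but the hint restricts the pool before priorities are considered.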

### `SamplingMessage`

interface SamplingMessage \{\
  [role](#samplingmessage-role): [Role](#role);\
  [content](#samplingmessage-content): [SamplingMessageContentBlock](#samplingmessagecontentblock) | [SamplingMessageContentBlock](#samplingmessagecontentblock)\[];\
  [\_meta](#samplingmessage-_meta)?: [MetaObject](#metaobject);\
}Describes a message issued to or received from an LLM API.  <details> <summary>Example: Single content block[Permalink](#samplingmessage-example-single-content-block)</summary><pre>`{  "role": "user",  "content": {    "type": "text",    "text": "What is the capital of France?"  }} `Copy</pre> </details> <details> <summary>Example: Multiple content blocks[Permalink](#samplingmessage-example-multiple-content-blocks)</summary><pre>`{  "role": "user",  "content": [    {      "type": "tool_result",      "toolUseId": "call_123",      "content": [{ "type": "text", "text": "Result 1" }]    },    {      "type": "tool_result",      "toolUseId": "call_456",      "content": [{ "type": "text", "text": "Result 2" }]    }  ]} `Copy</pre> </details>  DeprecatedDeprecated as of protocol version 2026-07-28 (SEP-2577).
Remains in the specification for at least twelve months; see the
deprecated features registry.  role: Role[Permalink](#samplingmessage-role)  content: SamplingMessageContentBlock | SamplingMessageContentBlock\[][Permalink](#samplingmessage-content)  \_meta?: MetaObject[Permalink](#samplingmessage-_meta)&#x20;

### `SamplingMessageContentBlock`

SamplingMessageContentBlock:\
  | [TextContent](#textcontent)\
  | [ImageContent](#imagecontent)\
  | [AudioContent](#audiocontent)\
  | [ToolUseContent](#toolusecontent)\
  | [ToolResultContent](#toolresultcontent)

**Deprecated** as of protocol version 2026-07-28 (SEP-2577). Remains in the specification for at least twelve months; see the deprecated features registry.

### `ToolChoice`

interface ToolChoice \{\
  [mode](#toolchoice-mode)?: "none" | "required" | "auto";\
}Controls tool selection behavior for sampling requests.   DeprecatedDeprecated as of protocol version 2026-07-28 (SEP-2577).
Remains in the specification for at least twelve months; see the
deprecated features registry.  mode?: "none" | "required" | "auto"[Permalink](#toolchoice-mode) Controls the tool use ability of the model: <ul> <li>`"auto"`: Model decides whether to use tools (default)</li> <li>`"required"`: Model MUST use at least one tool before completing</li> <li>`"none"`: Model MUST NOT use any tools</li> </ul>&#x20;
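
The three modes reduce to a simple condition on how many tools were used. The following check is an illustrative sketch; `satisfiesToolChoice` and its `toolUseCount` argument are hypothetical, and the schema does not prescribe how the condition is enforced.

```typescript
type ToolMode = "none" | "required" | "auto";

// Hypothetical helper: toolUseCount is the number of tool_use blocks produced.
function satisfiesToolChoice(
  choice: { mode?: ToolMode } | undefined,
  toolUseCount: number,
): boolean {
  const mode: ToolMode = choice?.mode ?? "auto"; // "auto" is the default.
  switch (mode) {
    case "none":
      return toolUseCount === 0;
    case "required":
      return toolUseCount >= 1;
    case "auto":
      return true;
  }
}
```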

### `ToolResultContent`

interface ToolResultContent \{\
  [type](#toolresultcontent-type): "tool_result";\
  [toolUseId](#toolresultcontent-tooluseid): string;\
  [content](#toolresultcontent-content): [ContentBlock](#contentblock)\[];\
  [structuredContent](#toolresultcontent-structuredcontent)?: unknown;\
  [isError](#toolresultcontent-iserror)?: boolean;\
  [\_meta](#toolresultcontent-_meta)?: [MetaObject](#metaobject);\
}The result of a tool use, provided by the user back to the assistant.  <details> <summary>Example: \`get_weather\` tool result[Permalink](#toolresultcontent-example-get_weather-tool-result)</summary><pre>`{  "type": "tool_result",  "toolUseId": "call_abc123",  "content": [    {      "type": "text",      "text": "Weather in Paris: 18°C, partly cloudy"    }  ]} `Copy</pre> </details>  DeprecatedDeprecated as of protocol version 2026-07-28 (SEP-2577).
Remains in the specification for at least twelve months; see the
deprecated features registry.  type: "tool_result"[Permalink](#toolresultcontent-type)  toolUseId: string[Permalink](#toolresultcontent-tooluseid) The ID of the tool use this result corresponds to. This MUST match the ID from a previous [ToolUseContent](#toolusecontent).  content: ContentBlock\[][Permalink](#toolresultcontent-content) The unstructured result content of the tool use. This has the same format as [CallToolResult.content](#calltoolresult-content) and can include text, images,
audio, resource links, and embedded resources.  structuredContent?: unknown[Permalink](#toolresultcontent-structuredcontent) An optional structured result value. This can be any JSON value (object, array, string, number, boolean, or null).
If the tool defined an [Tool.outputSchema](#tool-outputschema), this SHOULD conform to that schema.  isError?: boolean[Permalink](#toolresultcontent-iserror) Whether the tool use resulted in an error. If true, the content typically describes the error that occurred.
Default: false  \_meta?: MetaObject[Permalink](#toolresultcontent-_meta) Optional metadata about the tool result. Clients SHOULD preserve this field when
including tool results in subsequent sampling requests to enable caching optimizations.&#x20;
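
The `toolUseId` requirement can be checked with a single pass over the message history. This is a sketch with reduced block types; the `unmatchedToolResults` helper is hypothetical.

```typescript
// Reduced block shapes: only the fields needed for ID matching.
type HistoryBlock =
  | { type: "text"; text: string }
  | { type: "tool_use"; id: string }
  | { type: "tool_result"; toolUseId: string };

interface HistoryMessage {
  role: "user" | "assistant";
  content: HistoryBlock | HistoryBlock[];
}

// Hypothetical helper: returns each toolUseId that has no earlier tool_use block.
function unmatchedToolResults(messages: HistoryMessage[]): string[] {
  const seen = new Set<string>();
  const unmatched: string[] = [];
  for (const message of messages) {
    const blocks = Array.isArray(message.content) ? message.content : [message.content];
    for (const block of blocks) {
      if (block.type === "tool_use") {
        seen.add(block.id);
      } else if (block.type === "tool_result" && !seen.has(block.toolUseId)) {
        unmatched.push(block.toolUseId);
      }
    }
  }
  return unmatched;
}
```

Processing in order matters: a result that appears before its tool use is reported as unmatched.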

### `ToolUseContent`

interface ToolUseContent \{\
  [type](#toolusecontent-type): "tool_use";\
  [id](#toolusecontent-id): string;\
  [name](#toolusecontent-name): string;\
  [input](#toolusecontent-input): \{ \[key: string]: unknown };\
  [\_meta](#toolusecontent-_meta)?: [MetaObject](#metaobject);\
}A request from the assistant to call a tool.  <details> <summary>Example: \`get_weather\` tool use[Permalink](#toolusecontent-example-get_weather-tool-use)</summary><pre>`{  "type": "tool_use",  "id": "call_abc123",  "name": "get_weather",  "input": {    "city": "Paris"  }} `Copy</pre> </details>  DeprecatedDeprecated as of protocol version 2026-07-28 (SEP-2577).
Remains in the specification for at least twelve months; see the
deprecated features registry.  type: "tool_use"[Permalink](#toolusecontent-type)  id: string[Permalink](#toolusecontent-id) A unique identifier for this tool use. This ID is used to match tool results to their corresponding tool uses.  name: string[Permalink](#toolusecontent-name) The name of the tool to call.  input: \{ \[key: string]: unknown }[Permalink](#toolusecontent-input) The arguments to pass to the tool, conforming to the tool's input schema.  \_meta?: MetaObject[Permalink](#toolusecontent-_meta) Optional metadata about the tool use. Clients SHOULD preserve this field when
including tool uses in subsequent sampling requests to enable caching optimizations.&#x20;
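
To show how `id`, `name`, and `input` feed into a `ToolResultContent`, here is a minimal dispatch sketch. The handler registry, the synchronous text-only handlers, and the stub `get_weather` output are assumptions, and input schema validation is omitted.

```typescript
interface ToolUse {
  type: "tool_use";
  id: string;
  name: string;
  input: Record<string, unknown>;
}

interface ToolResult {
  type: "tool_result";
  toolUseId: string;
  content: { type: "text"; text: string }[];
  isError?: boolean;
}

// Hypothetical handler shape: synchronous, returns plain text.
type ToolHandler = (input: Record<string, unknown>) => string;

function runToolUse(use: ToolUse, handlers: Map<string, ToolHandler>): ToolResult {
  try {
    const handler = handlers.get(use.name);
    if (handler === undefined) throw new Error(`Unknown tool: ${use.name}`);
    const text = handler(use.input);
    // The result echoes the tool use's id as toolUseId.
    return { type: "tool_result", toolUseId: use.id, content: [{ type: "text", text }] };
  } catch (err) {
    // Failures are described in content and flagged with isError.
    const text = err instanceof Error ? err.message : String(err);
    return { type: "tool_result", toolUseId: use.id, content: [{ type: "text", text }], isError: true };
  }
}

// Stub handler for illustration only.
const handlers = new Map<string, ToolHandler>([
  ["get_weather", (input) => `Weather requested for ${String(input.city)}`],
]);
```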

## `server/discover`

### `DiscoverRequest`

interface DiscoverRequest \{\
  [jsonrpc](#discoverrequest-jsonrpc): "2.0";\
  [id](#discoverrequest-id): [RequestId](#requestid);\
  [method](#discoverrequest-method): "server/discover";\
  [params](#discoverrequest-params): [RequestParams](#requestparams);\
}A request from the client asking the server to advertise its supported
protocol versions, capabilities, and other metadata. Servers **MUST**
implement `server/discover`. Clients **MAY** call it but are not required
to — version negotiation can also happen inline via per-request `_meta`.  <details> <summary>Example: Discover request[Permalink](#discoverrequest-example-discover-request)</summary><pre>`{  "jsonrpc": "2.0",  "id": "discover-1",  "method": "server/discover",  "params": {    "_meta": {      "io.modelcontextprotocol/protocolVersion": "2026-07-28",      "io.modelcontextprotocol/clientInfo": {        "name": "ExampleClient",        "version": "1.0.0"      },      "io.modelcontextprotocol/clientCapabilities": {}    }  }} `Copy</pre> </details> jsonrpc: "2.0"[Permalink](#discoverrequest-jsonrpc)  Inherited from [JSONRPCRequest](#jsonrpcrequest).[jsonrpc](#jsonrpcrequest-jsonrpc) id: RequestId[Permalink](#discoverrequest-id)  Inherited from [JSONRPCRequest](#jsonrpcrequest).[id](#jsonrpcrequest-id) method: "server/discover"[Permalink](#discoverrequest-method)  Overrides [JSONRPCRequest](#jsonrpcrequest).[method](#jsonrpcrequest-method) params: RequestParams[Permalink](#discoverrequest-params)  Overrides [JSONRPCRequest](#jsonrpcrequest).[params](#jsonrpcrequest-params)

### `DiscoverResultResponse`

interface DiscoverResultResponse \{\
  [jsonrpc](#discoverresultresponse-jsonrpc): "2.0";\
  [id](#discoverresultresponse-id): [RequestId](#requestid);\
  [result](#discoverresultresponse-result): [DiscoverResult](#discoverresult);\
}A successful response from the server for a [server/discover](#discoverrequest) request.  <details> <summary>Example: Discover result response[Permalink](#discoverresultresponse-example-discover-result-response)</summary><pre>`{  "jsonrpc": "2.0",  "id": "discover-1",  "result": {    "resultType": "complete",    "supportedVersions": ["2026-07-28"],    "capabilities": {      "tools": {},      "resources": {}    },    "_meta": {      "io.modelcontextprotocol/serverInfo": {        "name": "ExampleServer",        "version": "1.0.0"      }    },    "ttlMs": 3600000,    "cacheScope": "public"  }} `Copy</pre> </details> jsonrpc: "2.0"[Permalink](#discoverresultresponse-jsonrpc)  Inherited from [JSONRPCResultResponse](#jsonrpcresultresponse).[jsonrpc](#jsonrpcresultresponse-jsonrpc) id: RequestId[Permalink](#discoverresultresponse-id)  Inherited from [JSONRPCResultResponse](#jsonrpcresultresponse).[id](#jsonrpcresultresponse-id) result: DiscoverResult[Permalink](#discoverresultresponse-result)  Overrides [JSONRPCResultResponse](#jsonrpcresultresponse).[result](#jsonrpcresultresponse-result)

### `DiscoverResult`

interface DiscoverResult \{\
  [\_meta](#discoverresult-_meta)?: [ResultMetaObject](#resultmetaobject);\
  [resultType](#discoverresult-resulttype): string;\
  [supportedVersions](#discoverresult-supportedversions): string\[];\
  [capabilities](#discoverresult-capabilities): [ServerCapabilities](#servercapabilities);\
  [instructions](#discoverresult-instructions)?: string;\
  [ttlMs](#discoverresult-ttlms): number;\
  [cacheScope](#discoverresult-cachescope): "public" | "private";\
  \[key: string]: unknown;\
}The result returned by the server for a [server/discover](#discoverrequest) request.  <details> <summary>Example: Server capabilities discovery[Permalink](#discoverresult-example-server-capabilities-discovery)</summary><pre>``{  "resultType": "complete",  "supportedVersions": ["2026-07-28"],  "capabilities": {    "tools": {},    "resources": {}  },  "_meta": {    "io.modelcontextprotocol/serverInfo": {      "name": "ExampleServer",      "version": "1.0.0"    }  },  "instructions": "This server provides weather and resource utilities. Prefer `get_weather` for forecast lookups.",  "ttlMs": 3600000,  "cacheScope": "public"} ``Copy</pre> </details> \_meta?: ResultMetaObject[Permalink](#discoverresult-_meta)  Inherited from CacheableResult.\_meta resultType: string[Permalink](#discoverresult-resulttype) Indicates the type of the result, which allows the client to determine
how to parse the result object. Servers implementing this protocol version MUST include this field.
For backward compatibility, when a client receives a result from a
server implementing an earlier protocol version (which does not include `resultType`), the client MUST treat the absent field as `"complete"`.  Inherited from CacheableResult.resultType supportedVersions: string\[][Permalink](#discoverresult-supportedversions) MCP Protocol Versions this server supports. The client should choose a
version from this list for use in subsequent requests.  capabilities: ServerCapabilities[Permalink](#discoverresult-capabilities) The capabilities of the server.  instructions?: string[Permalink](#discoverresult-instructions) Natural-language guidance describing the server and its features. This can be used by clients to improve an LLM's understanding of
available tools (e.g., by including it in a system prompt). It should
focus on information that helps the model use the server effectively
and should not duplicate information already in tool descriptions.  ttlMs: number[Permalink](#discoverresult-ttlms) A hint from the server indicating how long (in milliseconds) the
client MAY cache this response before re-fetching. Semantics are
analogous to HTTP Cache-Control max-age. <ul> <li>If 0, The response SHOULD be considered immediately stale,
The client MAY re-fetch every time the result is needed.</li> <li>If positive, the client SHOULD consider the result fresh for this many
milliseconds after receiving the response.</li> </ul>  Inherited from CacheableResult.ttlMs cacheScope: "public" | "private"[Permalink](#discoverresult-cachescope) Indicates the intended scope of the cached response, analogous to HTTP `Cache-Control: public` vs `Cache-Control: private`. <ul> <li>`"public"`: The response does not contain user-specific data. Any
client or intermediary (e.g., shared gateway, caching proxy) MAY cache
the response and serve it across authorization contexts.</li> <li>`"private"`: The response MAY be cached and reused only within the
same authorization context. Caches MUST NOT be shared across
authorization contexts (e.g., a different access token requires a
different cache).</li> </ul>  Inherited from CacheableResult.cacheScope
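
A minimal sketch of how a client might apply `supportedVersions`, `ttlMs`, and `cacheScope`. The names `pickVersion`, `ResultCache`, `requestKey`, and `authContext` are hypothetical, and the sketch assumes one cache instance per server and a caller-supplied clock in milliseconds.

```typescript
interface CacheHints {
  ttlMs: number;
  cacheScope: "public" | "private";
}

// Hypothetical helper: returns the client's most preferred version
// that the server also lists, or undefined if there is no overlap.
function pickVersion(serverVersions: string[], clientVersions: string[]): string | undefined {
  return clientVersions.find((v) => serverVersions.includes(v));
}

// Hypothetical cache; assumes one instance per server.
class ResultCache<T extends CacheHints> {
  private entries = new Map<string, { value: T; expiresAt: number }>();

  // Public entries ignore the authorization context; private entries include it.
  private key(scope: CacheHints["cacheScope"], requestKey: string, authContext: string): string {
    return JSON.stringify(scope === "public" ? [requestKey] : [requestKey, authContext]);
  }

  put(requestKey: string, authContext: string, value: T, receivedAt: number): void {
    // With ttlMs = 0 the entry expires at receivedAt, so it is stale immediately.
    this.entries.set(this.key(value.cacheScope, requestKey, authContext), {
      value,
      expiresAt: receivedAt + value.ttlMs,
    });
  }

  get(requestKey: string, authContext: string, now: number): T | undefined {
    // Prefer this context's private entry, then fall back to a shared public one.
    for (const scope of ["private", "public"] as const) {
      const entry = this.entries.get(this.key(scope, requestKey, authContext));
      if (entry !== undefined && now < entry.expiresAt) return entry.value;
    }
    return undefined;
  }
}
```

Folding the authorization context into the key means a private result stored under one access token cannot be returned for another.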

### `ClientCapabilities`

interface ClientCapabilities \{\
  [experimental](#clientcapabilities-experimental)?: \{ \[key: string]: [JSONObject](#jsonobject) };\
  [roots](#clientcapabilities-roots)?: \{};\
  [sampling](#clientcapabilities-sampling)?: \{ context?: [JSONObject](#jsonobject); tools?: [JSONObject](#jsonobject) };\
  [elicitation](#clientcapabilities-elicitation)?: \{ form?: [JSONObject](#jsonobject); url?: [JSONObject](#jsonobject) };\
  [extensions](#clientcapabilities-extensions)?: \{ \[key: string]: [JSONObject](#jsonobject) };\
}Capabilities a client may support. Known capabilities are defined here, in this schema, but this is not a closed set: any client can define its own, additional capabilities.  experimental?: \{ \[key: string]: JSONObject }[Permalink](#clientcapabilities-experimental) Experimental, non-standard capabilities that the client supports.  roots?: \{}[Permalink](#clientcapabilities-roots) Present if the client supports listing roots.    DeprecatedDeprecated as of protocol version 2026-07-28 (SEP-2577).
Remains in the specification for at least twelve months; see the
deprecated features registry.  <details> <summary>Example: Roots — minimum baseline support[Permalink](#clientcapabilities-example-roots-minimum-baseline-support)</summary><pre>`{  "roots": {}} `Copy</pre> </details> sampling?: \{ context?: JSONObject; tools?: JSONObject }[Permalink](#clientcapabilities-sampling) Present if the client supports sampling from an LLM.   Type Declaration <ul> <li> `Optional`context?: [JSONObject](#jsonobject) Whether the client supports context inclusion via `includeContext` parameter.
If not declared, servers SHOULD only use `includeContext: "none"` (or omit it). </li> <li> `Optional`tools?: [JSONObject](#jsonobject) Whether the client supports tool use via `tools` and `toolChoice` parameters. </li></ul>   DeprecatedDeprecated as of protocol version 2026-07-28 (SEP-2577).
Remains in the specification for at least twelve months; see the
deprecated features registry.  <details> <summary>Example: Sampling — minimum baseline support[Permalink](#clientcapabilities-example-sampling-minimum-baseline-support)</summary><pre>`{  "sampling": {}} `Copy</pre> </details> <details> <summary>Example: Sampling — tool use support[Permalink](#clientcapabilities-example-sampling-tool-use-support)</summary><pre>`{  "sampling": {    "tools": {}  }} `Copy</pre> </details> <details> <summary>Example: Sampling — context inclusion support (deprecated)[Permalink](#clientcapabilities-example-sampling-context-inclusion-support-deprecated)</summary><pre>`{  "sampling": {    "context": {}  }} `Copy</pre> </details> elicitation?: \{ form?: JSONObject; url?: JSONObject }[Permalink](#clientcapabilities-elicitation) Present if the client supports elicitation from the server.   <details> <summary>Example: Elicitation — form and URL mode support[Permalink](#clientcapabilities-example-elicitation-form-and-url-mode-support)</summary><pre>`{  "elicitation": {    "form": {},    "url": {}  }} `Copy</pre> </details> <details> <summary>Example: Elicitation — form mode only (implicit)[Permalink](#clientcapabilities-example-elicitation-form-mode-only-implicit)</summary><pre>`{  "elicitation": {}} `Copy</pre> </details> extensions?: \{ \[key: string]: JSONObject }[Permalink](#clientcapabilities-extensions) Optional MCP extensions that the client supports. Keys are extension identifiers
(e.g., "io.modelcontextprotocol/oauth-client-credentials"), and values are
per-extension settings objects. An empty object indicates support with no settings. Keys MUST follow the [`_meta` key naming rules](#metaobject), with a
mandatory prefix.   <details> <summary>Example: Extensions — MCP Apps (UI) extension with MIME type support[Permalink](#clientcapabilities-example-extensions-mcp-apps-ui-extension-with-mime-type-support)</summary><pre>`{  "extensions": {    "io.modelcontextprotocol/ui": {      "mimeTypes": ["text/html;profile=mcp-app"]    }  }} `Copy</pre> </details>
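
Client capabilities are signalled by the presence of a key, and an empty `elicitation` object implies form mode. A minimal sketch of how a server might read these fields follows. The helpers `elicitationModes` and `mayRequestContext` are hypothetical, and treating `{ "url": {} }` as URL mode only is an assumption of this sketch.

```typescript
type JSONObject = { [key: string]: unknown };

// Trimmed to the fields this sketch reads.
interface ClientCapabilities {
  sampling?: { context?: JSONObject; tools?: JSONObject };
  elicitation?: { form?: JSONObject; url?: JSONObject };
}

// Hypothetical helper: lists the elicitation modes the client declared.
function elicitationModes(caps: ClientCapabilities): Array<"form" | "url"> {
  const elicitation = caps.elicitation;
  if (elicitation === undefined) return []; // elicitation not supported
  // An empty object means form mode only (implicit).
  if (elicitation.form === undefined && elicitation.url === undefined) return ["form"];
  // Assumption: once any mode is declared, only the declared modes count.
  const modes: Array<"form" | "url"> = [];
  if (elicitation.form !== undefined) modes.push("form");
  if (elicitation.url !== undefined) modes.push("url");
  return modes;
}

// Hypothetical helper: true if includeContext values other than "none" are appropriate.
function mayRequestContext(caps: ClientCapabilities): boolean {
  return caps.sampling?.context !== undefined;
}

console.log(elicitationModes({ elicitation: {} })); // form mode only
console.log(mayRequestContext({ sampling: { tools: {} } })); // false
```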

### `Implementation`

interface Implementation \{\
  [icons](#implementation-icons)?: [Icon](#icon)\[];\
  [name](#implementation-name): string;\
  [title](#implementation-title)?: string;\
  [version](#implementation-version): string;\
  [description](#implementation-description)?: string;\
  [websiteUrl](#implementation-websiteurl)?: string;\
}Describes the MCP implementation.  icons?: Icon\[][Permalink](#implementation-icons) Optional set of sized icons that the client can display in a user interface. Clients that support rendering icons MUST support at least the following MIME types: <ul> <li>`image/png` - PNG images (safe, universal compatibility)</li> <li>`image/jpeg` (and `image/jpg`) - JPEG images (safe, universal compatibility)</li> </ul> Clients that support rendering icons SHOULD also support: <ul> <li>`image/svg+xml` - SVG images (scalable but requires security precautions)</li> <li>`image/webp` - WebP images (modern, efficient format)</li> </ul>  Inherited from Icons.icons name: string[Permalink](#implementation-name) Intended for programmatic or logical use, but used as a display name in past specs or fallback (if title isn't present).  Inherited from BaseMetadata.name title?: string[Permalink](#implementation-title) Intended for UI and end-user contexts — optimized to be human-readable and easily understood,
even by those unfamiliar with domain-specific terminology. If not provided, the name should be used for display (except for [Tool](#tool),
where `annotations.title` should be given precedence over using `name`,
if present).  Inherited from BaseMetadata.title version: string[Permalink](#implementation-version) The version of this implementation.  description?: string[Permalink](#implementation-description) An optional human-readable description of what this implementation does. This can be used by clients or servers to provide context about their purpose
and capabilities. For example, a server might describe the types of resources
or tools it provides, while a client might describe its intended use case.  websiteUrl?: string[Permalink](#implementation-websiteurl) An optional URL of the website for this implementation.&#x20;
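
The display-name fallback and the icon MIME rules can be sketched as below. The helpers `displayName` and `pickIcon` are hypothetical, the `Icon` shape is trimmed to `src` and `mimeType`, and skipping icons that declare no `mimeType` is a simplifying assumption.

```typescript
interface Icon {
  src: string;
  mimeType?: string;
}

interface Named {
  name: string;
  title?: string;
  annotations?: { title?: string }; // only meaningful for Tool
}

// Hypothetical helper: title first, then annotations.title (tools only), then name.
function displayName(item: Named): string {
  return item.title ?? item.annotations?.title ?? item.name;
}

// MIME types every icon-rendering client MUST support.
const REQUIRED_ICON_TYPES = ["image/png", "image/jpeg", "image/jpg"];

// Hypothetical helper: returns the first icon whose type the client can render.
// Assumption: icons without a mimeType are skipped.
function pickIcon(icons: Icon[], extraTypes: string[] = []): Icon | undefined {
  const supported = [...REQUIRED_ICON_TYPES, ...extraTypes];
  return icons.find((icon) => icon.mimeType !== undefined && supported.includes(icon.mimeType));
}

console.log(displayName({ name: "ExampleServer" })); // ExampleServer
```

A client that handles SVG safely could opt in by passing `["image/svg+xml"]` as `extraTypes`.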

### `ServerCapabilities`

interface ServerCapabilities \{\
  [experimental](#servercapabilities-experimental)?: \{ \[key: string]: [JSONObject](#jsonobject) };\
  [logging](#servercapabilities-logging)?: [JSONObject](#jsonobject);\
  [completions](#servercapabilities-completions)?: [JSONObject](#jsonobject);\
  [prompts](#servercapabilities-prompts)?: \{ listChanged?: boolean };\
  [resources](#servercapabilities-resources)?: \{ subscribe?: boolean; listChanged?: boolean };\
  [tools](#servercapabilities-tools)?: \{ listChanged?: boolean };\
  [extensions](#servercapabilities-extensions)?: \{ \[key: string]: [JSONObject](#jsonobject) };\
}Capabilities that a server may support. Known capabilities are defined here, in this schema, but this is not a closed set: any server can define its own, additional capabilities.  experimental?: \{ \[key: string]: JSONObject }[Permalink](#servercapabilities-experimental) Experimental, non-standard capabilities that the server supports.  logging?: JSONObject[Permalink](#servercapabilities-logging) Present if the server supports sending log messages to the client.    DeprecatedDeprecated as of protocol version 2026-07-28 (SEP-2577).
Remains in the specification for at least twelve months; see the
deprecated features registry.  <details> <summary>Example: Logging — minimum baseline support[Permalink](#servercapabilities-example-logging-minimum-baseline-support)</summary><pre>`{  "logging": {}} `Copy</pre> </details> completions?: JSONObject[Permalink](#servercapabilities-completions) Present if the server supports argument autocompletion suggestions.   <details> <summary>Example: Completions — minimum baseline support[Permalink](#servercapabilities-example-completions-minimum-baseline-support)</summary><pre>`{  "completions": {}} `Copy</pre> </details> prompts?: \{ listChanged?: boolean }[Permalink](#servercapabilities-prompts) Present if the server offers any prompt templates.   Type Declaration <ul> <li> `Optional`listChanged?: boolean Whether this server supports notifications for changes to the prompt list. </li></ul>  <details> <summary>Example: Prompts — minimum baseline support[Permalink](#servercapabilities-example-prompts-minimum-baseline-support)</summary><pre>`{  "prompts": {}} `Copy</pre> </details> <details> <summary>Example: Prompts — list changed notifications[Permalink](#servercapabilities-example-prompts-list-changed-notifications)</summary><pre>`{  "prompts": {    "listChanged": true  }} `Copy</pre> </details> resources?: \{ subscribe?: boolean; listChanged?: boolean }[Permalink](#servercapabilities-resources) Present if the server offers any resources to read.   Type Declaration <ul> <li> `Optional`subscribe?: boolean Whether this server supports subscribing to resource updates. </li> <li> `Optional`listChanged?: boolean Whether this server supports notifications for changes to the resource list. 
</li></ul>  <details> <summary>Example: Resources — minimum baseline support[Permalink](#servercapabilities-example-resources-minimum-baseline-support)</summary><pre>`{  "resources": {}} `Copy</pre> </details> <details> <summary>Example: Resources — subscription to individual resource updates (only)[Permalink](#servercapabilities-example-resources-subscription-to-individual-resource-updates-only)</summary><pre>`{  "resources": {    "subscribe": true  }} `Copy</pre> </details> <details> <summary>Example: Resources — list changed notifications (only)[Permalink](#servercapabilities-example-resources-list-changed-notifications-only)</summary><pre>`{  "resources": {    "listChanged": true  }} `Copy</pre> </details> <details> <summary>Example: Resources — all notifications[Permalink](#servercapabilities-example-resources-all-notifications)</summary><pre>`{  "resources": {    "subscribe": true,    "listChanged": true  }} `Copy</pre> </details> tools?: \{ listChanged?: boolean }[Permalink](#servercapabilities-tools) Present if the server offers any tools to call.   Type Declaration <ul> <li> `Optional`listChanged?: boolean Whether this server supports notifications for changes to the tool list. </li></ul>  <details> <summary>Example: Tools — minimum baseline support[Permalink](#servercapabilities-example-tools-minimum-baseline-support)</summary><pre>`{  "tools": {}} `Copy</pre> </details> <details> <summary>Example: Tools — list changed notifications[Permalink](#servercapabilities-example-tools-list-changed-notifications)</summary><pre>`{  "tools": {    "listChanged": true  }} `Copy</pre> </details> extensions?: \{ \[key: string]: JSONObject }[Permalink](#servercapabilities-extensions) Optional MCP extensions that the server supports. Keys are extension identifiers
(e.g., "io.modelcontextprotocol/tasks"), and values are per-extension settings
objects. An empty object indicates support with no settings. Keys MUST follow the [`_meta` key naming rules](#metaobject), with a
mandatory prefix.   <details> <summary>Example: Extensions — Tasks extension support[Permalink](#servercapabilities-example-extensions-tasks-extension-support)</summary><pre>`{  "extensions": {    "io.modelcontextprotocol/tasks": {}  }} `Copy</pre> </details>
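
Top-level server capabilities are declared by presence, while sub-features such as `subscribe` and `listChanged` are booleans. A minimal sketch of the distinction, where `summarize` and its output field names are hypothetical, and reading an omitted boolean as `false` is an assumption:

```typescript
type JSONObject = { [key: string]: unknown };

// Trimmed to the fields this sketch reads.
interface ServerCapabilities {
  resources?: { subscribe?: boolean; listChanged?: boolean };
  tools?: { listChanged?: boolean };
  extensions?: { [key: string]: JSONObject };
}

// Hypothetical helper: flattens the declaration into plain booleans.
function summarize(caps: ServerCapabilities) {
  return {
    // Presence check: an empty object still means the feature is offered.
    offersTools: caps.tools !== undefined,
    offersResources: caps.resources !== undefined,
    // Assumption: an omitted boolean is treated as false.
    toolListNotifications: caps.tools?.listChanged === true,
    resourceSubscriptions: caps.resources?.subscribe === true,
    // Extension support is also declared by presence of the key.
    tasksExtension: caps.extensions?.["io.modelcontextprotocol/tasks"] !== undefined,
  };
}

// Tools are offered here, but list-change notifications are not.
console.log(summarize({ tools: {} }));
```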

## `subscriptions/listen`

### `SubscriptionsListenRequest`

interface SubscriptionsListenRequest \{\
  [jsonrpc](#subscriptionslistenrequest-jsonrpc): "2.0";\
  [id](#subscriptionslistenrequest-id): [RequestId](#requestid);\
  [method](#subscriptionslistenrequest-method): "subscriptions/listen";\
  [params](#subscriptionslistenrequest-params): [SubscriptionsListenRequestParams](#subscriptionslistenrequestparams);\
}Sent from the client to open a long-lived channel for receiving notifications
outside the context of a specific request. Replaces the previous HTTP GET
endpoint and ensures consistent behavior between HTTP and STDIO.  <details> <summary>Example: Listen for tools and resource list changes[Permalink](#subscriptionslistenrequest-example-listen-for-tools-and-resource-list-changes)</summary><pre>`{  "jsonrpc": "2.0",  "id": "listen-1",  "method": "subscriptions/listen",  "params": {    "_meta": {      "io.modelcontextprotocol/protocolVersion": "2026-07-28",      "io.modelcontextprotocol/clientInfo": {        "name": "ExampleClient",        "version": "1.0.0"      },      "io.modelcontextprotocol/clientCapabilities": {}    },    "notifications": {      "toolsListChanged": true,      "resourceSubscriptions": ["file:///project/config.json"]    }  }} `Copy</pre> </details> jsonrpc: "2.0"[Permalink](#subscriptionslistenrequest-jsonrpc)  Inherited from [JSONRPCRequest](#jsonrpcrequest).[jsonrpc](#jsonrpcrequest-jsonrpc) id: RequestId[Permalink](#subscriptionslistenrequest-id)  Inherited from [JSONRPCRequest](#jsonrpcrequest).[id](#jsonrpcrequest-id) method: "subscriptions/listen"[Permalink](#subscriptionslistenrequest-method)  Overrides [JSONRPCRequest](#jsonrpcrequest).[method](#jsonrpcrequest-method) params: SubscriptionsListenRequestParams[Permalink](#subscriptionslistenrequest-params)  Overrides [JSONRPCRequest](#jsonrpcrequest).[params](#jsonrpcrequest-params)
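
A minimal sketch of how a client might assemble this request. The helper `buildListenRequest` is hypothetical, and opting in only to notifications the server advertises in its capabilities is a design choice of this sketch, not a requirement stated by the schema.

```typescript
interface SubscriptionFilter {
  toolsListChanged?: boolean;
  promptsListChanged?: boolean;
  resourcesListChanged?: boolean;
  resourceSubscriptions?: string[];
}

// Trimmed to the fields this sketch reads.
interface ServerCapabilities {
  prompts?: { listChanged?: boolean };
  resources?: { subscribe?: boolean; listChanged?: boolean };
  tools?: { listChanged?: boolean };
}

// Hypothetical helper. Assumption: request only what the server advertises.
function buildListenRequest(id: string | number, caps: ServerCapabilities, uris: string[]) {
  const notifications: SubscriptionFilter = {};
  if (caps.tools?.listChanged) notifications.toolsListChanged = true;
  if (caps.prompts?.listChanged) notifications.promptsListChanged = true;
  if (caps.resources?.listChanged) notifications.resourcesListChanged = true;
  if (caps.resources?.subscribe && uris.length > 0) notifications.resourceSubscriptions = uris;

  return {
    jsonrpc: "2.0" as const,
    id,
    method: "subscriptions/listen" as const,
    params: {
      _meta: {
        "io.modelcontextprotocol/protocolVersion": "2026-07-28",
        "io.modelcontextprotocol/clientInfo": { name: "ExampleClient", version: "1.0.0" },
        "io.modelcontextprotocol/clientCapabilities": {},
      },
      notifications,
    },
  };
}

const listenRequest = buildListenRequest(
  "listen-1",
  { tools: { listChanged: true }, resources: { subscribe: true } },
  ["file:///project/config.json"],
);
console.log(JSON.stringify(listenRequest, null, 2));
```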

### `SubscriptionsListenRequestParams`

interface SubscriptionsListenRequestParams \{\
  [\_meta](#subscriptionslistenrequestparams-_meta): [RequestMetaObject](#requestmetaobject);\
  [notifications](#subscriptionslistenrequestparams-notifications): [SubscriptionFilter](#subscriptionfilter);\
}Parameters for a [subscriptions/listen](#subscriptionslistenrequest) request.  \_meta: RequestMetaObject[Permalink](#subscriptionslistenrequestparams-_meta)  Inherited from [RequestParams](#requestparams).[\_meta](#requestparams-_meta) notifications: SubscriptionFilter[Permalink](#subscriptionslistenrequestparams-notifications) The notifications the client opts in to on this stream. The server **MUST NOT** send notification types the client has not explicitly
requested.&#x20;

### `SubscriptionsListenResultResponse`

interface SubscriptionsListenResultResponse \{\
  [jsonrpc](#subscriptionslistenresultresponse-jsonrpc): "2.0";\
  [id](#subscriptionslistenresultresponse-id): [RequestId](#requestid);\
  [result](#subscriptionslistenresultresponse-result): [SubscriptionsListenResult](#subscriptionslistenresult);\
}A successful response from the server for a [subscriptions/listen](#subscriptionslistenrequest)
request, sent when the server tears the subscription down gracefully.  <details> <summary>Example: Subscription closed gracefully response[Permalink](#subscriptionslistenresultresponse-example-subscription-closed-gracefully-response)</summary><pre>`{  "jsonrpc": "2.0",  "id": "listen-1",  "result": {    "resultType": "complete",    "_meta": {      "io.modelcontextprotocol/subscriptionId": "listen-1"    }  }} `Copy</pre> </details> jsonrpc: "2.0"[Permalink](#subscriptionslistenresultresponse-jsonrpc)  Inherited from [JSONRPCResultResponse](#jsonrpcresultresponse).[jsonrpc](#jsonrpcresultresponse-jsonrpc) id: RequestId[Permalink](#subscriptionslistenresultresponse-id)  Inherited from [JSONRPCResultResponse](#jsonrpcresultresponse).[id](#jsonrpcresultresponse-id) result: SubscriptionsListenResult[Permalink](#subscriptionslistenresultresponse-result)  Overrides [JSONRPCResultResponse](#jsonrpcresultresponse).[result](#jsonrpcresultresponse-result)

### `SubscriptionsListenResult`

interface SubscriptionsListenResult \{\
  [resultType](#subscriptionslistenresult-resulttype): string;\
  [\_meta](#subscriptionslistenresult-_meta): [SubscriptionsListenResultMetaObject](#subscriptionslistenresultmetaobject);\
  \[key: string]: unknown;\
}The response to a [subscriptions/listen](#subscriptionslistenrequest)
request, signalling that the subscription has ended gracefully (for example,
during server shutdown). Because the listen stream is long-lived, this result
is sent only when the server tears the subscription down; an abrupt transport
close carries no response. The result body is otherwise empty.  <details> <summary>Example: Subscription closed gracefully[Permalink](#subscriptionslistenresult-example-subscription-closed-gracefully)</summary><pre>`{  "resultType": "complete",  "_meta": {    "io.modelcontextprotocol/subscriptionId": "listen-1"  }} `Copy</pre> </details> resultType: string[Permalink](#subscriptionslistenresult-resulttype) Indicates the type of the result, which allows the client to determine
how to parse the result object. Servers implementing this protocol version MUST include this field.
For backward compatibility, when a client receives a result from a
server implementing an earlier protocol version (which does not include `resultType`), the client MUST treat the absent field as `"complete"`.  Inherited from [Result](#result).[resultType](#result-resulttype) \_meta: SubscriptionsListenResultMetaObject[Permalink](#subscriptionslistenresult-_meta)  Overrides [Result](#result).[\_meta](#result-_meta)

### `SubscriptionFilter`

interface SubscriptionFilter \{\
  [toolsListChanged](#subscriptionfilter-toolslistchanged)?: boolean;\
  [promptsListChanged](#subscriptionfilter-promptslistchanged)?: boolean;\
  [resourcesListChanged](#subscriptionfilter-resourceslistchanged)?: boolean;\
  [resourceSubscriptions](#subscriptionfilter-resourcesubscriptions)?: string\[];\
}The set of notification types a client may opt in to on a [subscriptions/listen](#subscriptionslistenrequest) request. Each notification type is **opt-in**; the server **MUST NOT** send
notification types the client has not explicitly requested here.  toolsListChanged?: boolean[Permalink](#subscriptionfilter-toolslistchanged) If true, receive [notifications/tools/list_changed](#toollistchangednotification).  promptsListChanged?: boolean[Permalink](#subscriptionfilter-promptslistchanged) If true, receive [notifications/prompts/list_changed](#promptlistchangednotification).  resourcesListChanged?: boolean[Permalink](#subscriptionfilter-resourceslistchanged) If true, receive [notifications/resources/list_changed](#resourcelistchangednotification).  resourceSubscriptions?: string\[][Permalink](#subscriptionfilter-resourcesubscriptions) Subscribe to [notifications/resources/updated](#resourceupdatednotification) for these resource URIs.
Replaces the former `resources/subscribe` RPC.&#x20;
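
A minimal sketch of how a server might enforce the opt-in rule before writing to the stream. The helper `shouldDeliver` is hypothetical, it covers only the four notification types listed above, and exact string matching of resource URIs is an assumption.

```typescript
interface SubscriptionFilter {
  toolsListChanged?: boolean;
  promptsListChanged?: boolean;
  resourcesListChanged?: boolean;
  resourceSubscriptions?: string[];
}

// Hypothetical helper: true only if the client explicitly requested this notification.
function shouldDeliver(filter: SubscriptionFilter, method: string, uri?: string): boolean {
  switch (method) {
    case "notifications/tools/list_changed":
      return filter.toolsListChanged === true;
    case "notifications/prompts/list_changed":
      return filter.promptsListChanged === true;
    case "notifications/resources/list_changed":
      return filter.resourcesListChanged === true;
    case "notifications/resources/updated":
      // Assumption: URIs are compared by exact string match.
      return uri !== undefined && (filter.resourceSubscriptions ?? []).includes(uri);
    default:
      // The filter has no field for this method, so it was not requested.
      return false;
  }
}

console.log(shouldDeliver({ toolsListChanged: true }, "notifications/prompts/list_changed")); // false
```

Defaulting to `false` keeps the check aligned with the **MUST NOT** rule: anything not named in the filter is withheld.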

### `SubscriptionsListenResultMetaObject`

interface SubscriptionsListenResultMetaObject \{\
  ["io.modelcontextprotocol/serverInfo"](#subscriptionslistenresultmetaobject-iomodelcontextprotocolserverinfo)?: [Implementation](#implementation);\
  ["io.modelcontextprotocol/subscriptionId"](#subscriptionslistenresultmetaobject-iomodelcontextprotocolsubscriptionid): [RequestId](#requestid);\
  \[key: string]: unknown;\
}Extends [ResultMetaObject](#resultmetaobject) with the subscription-stream identifier carried by a [SubscriptionsListenResult](#subscriptionslistenresult). All key naming rules from `MetaObject` apply.   See[MetaObject](#metaobject) for key naming rules and reserved prefixes.  "io.modelcontextprotocol/serverInfo"?: Implementation[Permalink](#subscriptionslistenresultmetaobject-iomodelcontextprotocolserverinfo) Identifies the server software producing the response. Servers SHOULD
include this field on every response unless specifically configured not
to do so. The [Implementation](#implementation) schema requires `name` and `version`; other
fields are optional. The value is self-reported by the server and is not verified by the
protocol. It is intended for display, logging, and debugging. Clients
SHOULD NOT use it to change their behavior, and SHOULD NOT rely on it for
security decisions.  Inherited from [ResultMetaObject](#resultmetaobject).[io.modelcontextprotocol/serverInfo](#resultmetaobject-iomodelcontextprotocolserverinfo) "io.modelcontextprotocol/subscriptionId": RequestId[Permalink](#subscriptionslistenresultmetaobject-iomodelcontextprotocolsubscriptionid) Identifies the subscription stream this response closes, so the client can
correlate it with the originating subscription — mirroring the same key on
the stream's notifications. The value is the JSON-RPC ID of the `subscriptions/listen` request that opened the stream (and equals this
response's `id`).&#x20;
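
A minimal sketch of how a client might use this identifier to tell a graceful close from an abrupt one. The `SubscriptionTracker` class and its methods are hypothetical, `RequestId` is assumed to be a string or a number, and the sketch assumes one tracker per transport.

```typescript
type RequestId = string | number; // assumption for this sketch

const SUBSCRIPTION_ID_KEY = "io.modelcontextprotocol/subscriptionId";

interface SubscriptionsListenResult {
  resultType: string;
  _meta: { [SUBSCRIPTION_ID_KEY]: RequestId };
}

// Hypothetical tracker; assumes one instance per transport.
class SubscriptionTracker {
  private active = new Set<RequestId>();

  // Call when sending subscriptions/listen, with that request's id.
  opened(id: RequestId): void {
    this.active.add(id);
  }

  // Graceful teardown: returns true if the id matched an active subscription.
  closedGracefully(result: SubscriptionsListenResult): boolean {
    return this.active.delete(result._meta[SUBSCRIPTION_ID_KEY]);
  }

  // Abrupt close carries no response, so every id still tracked ended without one.
  transportClosed(): RequestId[] {
    const dropped = Array.from(this.active);
    this.active.clear();
    return dropped;
  }
}
```

The IDs returned by `transportClosed` are the subscriptions a client might choose to re-establish after reconnecting.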

## `tools/call`

### `CallToolRequest`

interface CallToolRequest \{\
  [jsonrpc](#calltoolrequest-jsonrpc): "2.0";\
  [id](#calltoolrequest-id): [RequestId](#requestid);\
  [method](#calltoolrequest-method): "tools/call";\
  [params](#calltoolrequest-params): [CallToolRequestParams](#calltoolrequestparams);\
}Used by the client to invoke a tool provided by the server.  <details> <summary>Example: Call tool request[Permalink](#calltoolrequest-example-call-tool-request)</summary><pre>`{  "jsonrpc": "2.0",  "id": "call-tool-example",  "method": "tools/call",  "params": {    "_meta": {      "io.modelcontextprotocol/protocolVersion": "2026-07-28",      "io.modelcontextprotocol/clientInfo": {        "name": "ExampleClient",        "version": "1.0.0"      },      "io.modelcontextprotocol/clientCapabilities": {}    },    "name": "get_weather",    "arguments": {      "location": "New York"    }  }} `Copy</pre> </details> jsonrpc: "2.0"[Permalink](#calltoolrequest-jsonrpc)  Inherited from [JSONRPCRequest](#jsonrpcrequest).[jsonrpc](#jsonrpcrequest-jsonrpc) id: RequestId[Permalink](#calltoolrequest-id)  Inherited from [JSONRPCRequest](#jsonrpcrequest).[id](#jsonrpcrequest-id) method: "tools/call"[Permalink](#calltoolrequest-method)  Overrides [JSONRPCRequest](#jsonrpcrequest).[method](#jsonrpcrequest-method) params: CallToolRequestParams[Permalink](#calltoolrequest-params)  Overrides [JSONRPCRequest](#jsonrpcrequest).[params](#jsonrpcrequest-params)

### `CallToolRequestParams`

interface CallToolRequestParams \{\
  [\_meta](#calltoolrequestparams-_meta): [RequestMetaObject](#requestmetaobject);\
  [inputResponses](#calltoolrequestparams-inputresponses)?: [InputResponses](#inputresponses);\
  [requestState](#calltoolrequestparams-requeststate)?: string;\
  [name](#calltoolrequestparams-name): string;\
  [arguments](#calltoolrequestparams-arguments)?: \{ \[key: string]: unknown };\
}Parameters for a `tools/call` request.  <details> <summary>Example: \`get_weather\` tool call params[Permalink](#calltoolrequestparams-example-get_weather-tool-call-params)</summary><pre>`{  "_meta": {    "io.modelcontextprotocol/protocolVersion": "2026-07-28",    "io.modelcontextprotocol/clientInfo": {      "name": "ExampleClient",      "version": "1.0.0"    },    "io.modelcontextprotocol/clientCapabilities": {}  },  "name": "get_weather",  "arguments": {    "location": "New York"  }} `Copy</pre> </details> <details> <summary>Example: Tool call params with progress token[Permalink](#calltoolrequestparams-example-tool-call-params-with-progress-token)</summary><pre>`{  "_meta": {    "io.modelcontextprotocol/protocolVersion": "2026-07-28",    "io.modelcontextprotocol/clientInfo": {      "name": "ExampleClient",      "version": "1.0.0"    },    "io.modelcontextprotocol/clientCapabilities": {},    "progressToken": "oivaizmir"  },  "name": "build_simulation",  "arguments": {    "city": "Micropolis"  }} `Copy</pre> </details> \_meta: RequestMetaObject[Permalink](#calltoolrequestparams-_meta)  Inherited from [InputResponseRequestParams](#inputresponserequestparams).[\_meta](#inputresponserequestparams-_meta) inputResponses?: InputResponses[Permalink](#calltoolrequestparams-inputresponses)  Inherited from [InputResponseRequestParams](#inputresponserequestparams).[inputResponses](#inputresponserequestparams-inputresponses) requestState?: string[Permalink](#calltoolrequestparams-requeststate)  Inherited from [InputResponseRequestParams](#inputresponserequestparams).[requestState](#inputresponserequestparams-requeststate) name: string[Permalink](#calltoolrequestparams-name) The name of the tool.  arguments?: \{ \[key: string]: unknown }[Permalink](#calltoolrequestparams-arguments) Arguments to use for the tool call.&#x20;

### `CallToolResultResponse`

interface CallToolResultResponse \{\
  [jsonrpc](#calltoolresultresponse-jsonrpc): "2.0";\
  [id](#calltoolresultresponse-id): [RequestId](#requestid);\
  [result](#calltoolresultresponse-result): [InputRequiredResult](#inputrequiredresult) | [CallToolResult](#calltoolresult);\
}A successful response from the server for a [tools/call](#calltoolrequest) request.  <details> <summary>Example: Call tool result response[Permalink](#calltoolresultresponse-example-call-tool-result-response)</summary><pre>`{  "jsonrpc": "2.0",  "id": "call-tool-example",  "result": {    "resultType": "complete",    "content": [      {        "type": "text",        "text": "Current weather in New York:\nTemperature: 72°F\nConditions: Partly cloudy"      }    ],    "isError": false  }} `Copy</pre> </details> jsonrpc: "2.0"[Permalink](#calltoolresultresponse-jsonrpc)  Inherited from [JSONRPCResultResponse](#jsonrpcresultresponse).[jsonrpc](#jsonrpcresultresponse-jsonrpc) id: RequestId[Permalink](#calltoolresultresponse-id)  Inherited from [JSONRPCResultResponse](#jsonrpcresultresponse).[id](#jsonrpcresultresponse-id) result: InputRequiredResult | CallToolResult[Permalink](#calltoolresultresponse-result)  Overrides [JSONRPCResultResponse](#jsonrpcresultresponse).[result](#jsonrpcresultresponse-result)
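
Because `result` is a union, a client has to inspect `resultType` before parsing the rest. A minimal sketch of that branch, assuming that an `InputRequiredResult` carries a `resultType` other than `"complete"`; the helper `classifyToolResult` and its return labels are hypothetical.

```typescript
// Loosely typed result, as decoded off the wire.
interface RawResult {
  resultType?: string;
  isError?: boolean;
  [key: string]: unknown;
}

// Hypothetical labels for this sketch.
type Outcome = "tool-success" | "tool-error" | "not-complete";

function classifyToolResult(result: RawResult): Outcome {
  // Earlier protocol versions omit resultType; treat the absent field as "complete".
  const resultType = result.resultType ?? "complete";
  // Assumption: any other value is not a CallToolResult (e.g., an InputRequiredResult).
  if (resultType !== "complete") return "not-complete";
  // An unset isError means the call succeeded.
  return result.isError === true ? "tool-error" : "tool-success";
}

console.log(classifyToolResult({ content: [] })); // tool-success
```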

### `CallToolResult`

interface CallToolResult \{\
  [\_meta](#calltoolresult-_meta)?: [ResultMetaObject](#resultmetaobject);\
  [resultType](#calltoolresult-resulttype): string;\
  [content](#calltoolresult-content): [ContentBlock](#contentblock)\[];\
  [structuredContent](#calltoolresult-structuredcontent)?: unknown;\
  [isError](#calltoolresult-iserror)?: boolean;\
  \[key: string]: unknown;\
}The result returned by the server for a [tools/call](#calltoolrequest) request.  <details> <summary>Example: Result with unstructured text[Permalink](#calltoolresult-example-result-with-unstructured-text)</summary><pre>`{  "resultType": "complete",  "content": [    {      "type": "text",      "text": "Current weather in New York:\nTemperature: 72°F\nConditions: Partly cloudy"    }  ],  "isError": false} `Copy</pre> </details> <details> <summary>Example: Result with structured content[Permalink](#calltoolresult-example-result-with-structured-content)</summary><pre>`{  "resultType": "complete",  "content": [    {      "type": "text",      "text": "{\"temperature\": 22.5, \"conditions\": \"Partly cloudy\", \"humidity\": 65}"    }  ],  "structuredContent": {    "temperature": 22.5,    "conditions": "Partly cloudy",    "humidity": 65  }} `Copy</pre> </details> <details> <summary>Example: Invalid tool input error[Permalink](#calltoolresult-example-invalid-tool-input-error)</summary><pre>`{  "resultType": "complete",  "content": [    {      "type": "text",      "text": "Invalid departure date: must be in the future. Current date is 08/08/2025."    }  ],  "isError": true} `Copy</pre> </details> <details> <summary>Example: Missing required tool argument[Permalink](#calltoolresult-example-missing-required-tool-argument)</summary><pre>`{  "resultType": "complete",  "content": [    {      "type": "text",      "text": "Invalid arguments for tool calculate: Missing required property 'expression'"    }  ],  "isError": true} `Copy</pre> </details> \_meta?: ResultMetaObject[Permalink](#calltoolresult-_meta)  Inherited from [Result](#result).[\_meta](#result-_meta) resultType: string[Permalink](#calltoolresult-resulttype) Indicates the type of the result, which allows the client to determine
how to parse the result object. Servers implementing this protocol version MUST include this field.
For backward compatibility, when a client receives a result from a
server implementing an earlier protocol version (which does not include `resultType`), the client MUST treat the absent field as `"complete"`.  Inherited from [Result](#result).[resultType](#result-resulttype) content: ContentBlock\[][Permalink](#calltoolresult-content) A list of content objects that represent the unstructured result of the tool call.  structuredContent?: unknown[Permalink](#calltoolresult-structuredcontent) An optional JSON value that represents the structured result of the tool call. This can be any JSON value (object, array, string, number, boolean, or null)
that conforms to the tool's outputSchema if one is defined.  isError?: boolean[Permalink](#calltoolresult-iserror) Whether the tool call ended in an error. If not set, this is assumed to be false (the call was successful). Any errors that originate from the tool SHOULD be reported inside the result
object, with `isError` set to true, *not* as an MCP protocol-level error
response. Otherwise, the LLM would not be able to see that an error occurred
and self-correct. However, any errors in *finding* the tool, an error indicating that the
server does not support tool calls, or any other exceptional conditions,
should be reported as an MCP error response.&#x20;
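
A minimal sketch of this split on the server side. The `handleCall` function, the `ToolHandler` type, and the handler map are hypothetical; handlers are synchronous and return text for brevity; and using the JSON-RPC "Invalid params" code `-32602` for an unknown tool is an assumption of this sketch.

```typescript
type ToolArgs = { [key: string]: unknown };
type ToolHandler = (args: ToolArgs) => string; // hypothetical, synchronous for brevity

interface CallToolResult {
  resultType: string;
  content: Array<{ type: "text"; text: string }>;
  isError?: boolean;
}

type CallOutcome =
  | { result: CallToolResult }
  | { error: { code: number; message: string } };

function handleCall(tools: Map<string, ToolHandler>, toolName: string, args: ToolArgs = {}): CallOutcome {
  const handler = tools.get(toolName);
  if (handler === undefined) {
    // Failing to find the tool is a protocol-level error.
    // Assumption: -32602 (JSON-RPC "Invalid params") is used for this case.
    return { error: { code: -32602, message: `Unknown tool: ${toolName}` } };
  }
  try {
    return { result: { resultType: "complete", content: [{ type: "text", text: handler(args) }] } };
  } catch (err) {
    // Errors raised by the tool go in the result so the LLM can see them.
    const text = err instanceof Error ? err.message : String(err);
    return { result: { resultType: "complete", content: [{ type: "text", text }], isError: true } };
  }
}
```

A real server may want to sanitize the error text first, since it is forwarded to the model verbatim here.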

## `tools/list`

### `ListToolsRequest`

interface ListToolsRequest \{\
  [jsonrpc](#listtoolsrequest-jsonrpc): "2.0";\
  [id](#listtoolsrequest-id): [RequestId](#requestid);\
  [params](#listtoolsrequest-params): [PaginatedRequestParams](#paginatedrequestparams);\
  [method](#listtoolsrequest-method): "tools/list";\
}Sent from the client to request a list of tools the server has.  <details> <summary>Example: List tools request[Permalink](#listtoolsrequest-example-list-tools-request)</summary><pre>`{  "jsonrpc": "2.0",  "id": "list-tools-example",  "method": "tools/list",  "params": {    "_meta": {      "io.modelcontextprotocol/protocolVersion": "2026-07-28",      "io.modelcontextprotocol/clientInfo": {        "name": "ExampleClient",        "version": "1.0.0"      },      "io.modelcontextprotocol/clientCapabilities": {}    }  }} `Copy</pre> </details> jsonrpc: "2.0"[Permalink](#listtoolsrequest-jsonrpc)  Inherited from PaginatedRequest.jsonrpc id: RequestId[Permalink](#listtoolsrequest-id)  Inherited from PaginatedRequest.id params: PaginatedRequestParams[Permalink](#listtoolsrequest-params)  Inherited from PaginatedRequest.params method: "tools/list"[Permalink](#listtoolsrequest-method)  Overrides PaginatedRequest.method

### `ListToolsResultResponse`

interface ListToolsResultResponse \{\
  [jsonrpc](#listtoolsresultresponse-jsonrpc): "2.0";\
  [id](#listtoolsresultresponse-id): [RequestId](#requestid);\
  [result](#listtoolsresultresponse-result): [ListToolsResult](#listtoolsresult);\
}A successful response from the server for a [tools/list](#listtoolsrequest) request.  <details> <summary>Example: List tools result response[Permalink](#listtoolsresultresponse-example-list-tools-result-response)</summary><pre>`{  "jsonrpc": "2.0",  "id": "list-tools-example",  "result": {    "resultType": "complete",    "tools": [      {        "name": "get_weather",        "title": "Weather Information Provider",        "description": "Get current weather information for a location",        "inputSchema": {          "type": "object",          "properties": {            "location": {              "type": "string",              "description": "City name or zip code"            }          },          "required": ["location"]        },        "icons": [          {            "src": "https://example.com/weather-icon.png",            "mimeType": "image/png",            "sizes": ["48x48"]          }        ]      }    ],    "nextCursor": "next-page-cursor",    "ttlMs": 3600000,    "cacheScope": "public"  }} `Copy</pre> </details> jsonrpc: "2.0"[Permalink](#listtoolsresultresponse-jsonrpc)  Inherited from [JSONRPCResultResponse](#jsonrpcresultresponse).[jsonrpc](#jsonrpcresultresponse-jsonrpc) id: RequestId[Permalink](#listtoolsresultresponse-id)  Inherited from [JSONRPCResultResponse](#jsonrpcresultresponse).[id](#jsonrpcresultresponse-id) result: ListToolsResult[Permalink](#listtoolsresultresponse-result)  Overrides [JSONRPCResultResponse](#jsonrpcresultresponse).[result](#jsonrpcresultresponse-result)
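
The `nextCursor` value in this response drives pagination. A minimal sketch of a client collecting every page, where `listAllTools` and the `fetchPage` callback are hypothetical; the sketch assumes the callback sends one `tools/list` request carrying the given cursor, and that an absent `nextCursor` marks the last page.

```typescript
// Trimmed to the fields this sketch reads.
interface Tool {
  name: string;
}

interface ListToolsPage {
  tools: Tool[];
  nextCursor?: string;
}

// Hypothetical callback: performs one tools/list request for the given cursor.
type FetchPage = (cursor: string | undefined) => Promise<ListToolsPage>;

async function listAllTools(fetchPage: FetchPage): Promise<Tool[]> {
  const tools: Tool[] = [];
  let cursor: string | undefined = undefined; // the first request has no cursor
  do {
    const page: ListToolsPage = await fetchPage(cursor);
    tools.push(...page.tools);
    // The cursor is opaque: pass it back unchanged rather than parsing it.
    cursor = page.nextCursor;
  } while (cursor !== undefined); // assumption: no cursor means no more pages
  return tools;
}
```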

### `ListToolsResult`

interface ListToolsResult \{\
  [\_meta](#listtoolsresult-_meta)?: [ResultMetaObject](#resultmetaobject);\
  [resultType](#listtoolsresult-resulttype): string;\
  [nextCursor](#listtoolsresult-nextcursor)?: string;\
  [ttlMs](#listtoolsresult-ttlms): number;\
  [cacheScope](#listtoolsresult-cachescope): "public" | "private";\
  [tools](#listtoolsresult-tools): [Tool](#tool)\[];\
  \[key: string]: unknown;\
}The result returned by the server for a [tools/list](#listtoolsrequest) request.  <details> <summary>Example: Tools list with cursor and TTL[Permalink](#listtoolsresult-example-tools-list-with-cursor-and-ttl)</summary><pre>`{  "resultType": "complete",  "tools": [    {      "name": "get_weather",      "title": "Weather Information Provider",      "description": "Get current weather information for a location",      "inputSchema": {        "type": "object",        "properties": {          "location": {            "type": "string",            "description": "City name or zip code"          }        },        "required": ["location"]      },      "icons": [        {          "src": "https://example.com/weather-icon.png",          "mimeType": "image/png",          "sizes": ["48x48"]        }      ]    }  ],  "nextCursor": "next-page-cursor",  "ttlMs": 300000,  "cacheScope": "public"} `Copy</pre> </details> \_meta?: ResultMetaObject[Permalink](#listtoolsresult-_meta)  Inherited from PaginatedResult.\_meta resultType: string[Permalink](#listtoolsresult-resulttype) Indicates the type of the result, which allows the client to determine
how to parse the result object. Servers implementing this protocol version MUST include this field.
For backward compatibility, when a client receives a result from a
server implementing an earlier protocol version (which does not include `resultType`), the client MUST treat the absent field as `"complete"`.  Inherited from PaginatedResult.resultType nextCursor?: string[Permalink](#listtoolsresult-nextcursor) An opaque token representing the pagination position after the last returned result.
If present, there may be more results available.  Inherited from PaginatedResult.nextCursor ttlMs: number[Permalink](#listtoolsresult-ttlms) A hint from the server indicating how long (in milliseconds) the
client MAY cache this response before re-fetching. Semantics are
analogous to HTTP Cache-Control max-age. <ul> <li>If 0, The response SHOULD be considered immediately stale,
The client MAY re-fetch every time the result is needed.</li> <li>If positive, the client SHOULD consider the result fresh for this many
milliseconds after receiving the response.</li> </ul>  Inherited from CacheableResult.ttlMs cacheScope: "public" | "private"[Permalink](#listtoolsresult-cachescope) Indicates the intended scope of the cached response, analogous to HTTP `Cache-Control: public` vs `Cache-Control: private`. <ul> <li>`"public"`: The response does not contain user-specific data. Any
client or intermediary (e.g., shared gateway, caching proxy) MAY cache
the response and serve it across authorization contexts.</li> <li>`"private"`: The response MAY be cached and reused only within the
same authorization context. Caches MUST NOT be shared across
authorization contexts (e.g., a different access token requires a
different cache).</li> </ul>  Inherited from CacheableResult.cacheScope tools: Tool\[][Permalink](#listtoolsresult-tools)&#x20;
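
The `resultType`, `ttlMs`, and `cacheScope` rules can be sketched as a small in-memory cache. `ToolListCache`, `effectiveResultType`, `requestKey` (assumed to identify the server and the requested page), and `authContext` (assumed to be a stable identifier for the caller's authorization context) are hypothetical names.

```typescript
// Trimmed view of ListToolsResult; resultType may be absent on older servers.
interface CacheableToolList {
  resultType?: string;
  ttlMs: number;
  cacheScope: "public" | "private";
  tools: { name: string }[];
}

// Hypothetical helper: an absent resultType is treated as "complete".
function effectiveResultType(result: CacheableToolList): string {
  return result.resultType ?? "complete";
}

// Hypothetical cache; times are milliseconds supplied by the caller.
class ToolListCache {
  private entries = new Map<string, { result: CacheableToolList; expiresAt: number }>();

  put(requestKey: string, authContext: string, result: CacheableToolList, receivedAt: number): void {
    // Public results share one slot; private results get one slot per context.
    const scope = result.cacheScope === "public" ? null : authContext;
    this.entries.set(JSON.stringify([requestKey, scope]), {
      result,
      expiresAt: receivedAt + result.ttlMs, // ttlMs of 0 is stale immediately
    });
  }

  get(requestKey: string, authContext: string, now: number): CacheableToolList | undefined {
    // Check this context's private slot first, then the shared public slot.
    for (const scope of [authContext, null]) {
      const entry = this.entries.get(JSON.stringify([requestKey, scope]));
      if (entry !== undefined && now < entry.expiresAt) {
        return entry.result;
      }
    }
    return undefined;
  }
}
```

Making the authorization context part of the key means a `"private"` entry stored for one access token is never found by a lookup made under another.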

### `Tool`

interface Tool \{\
  [icons](#tool-icons)?: [Icon](#icon)\[];\
  [name](#tool-name): string;\
  [title](#tool-title)?: string;\
  [description](#tool-description)?: string;\
  [inputSchema](#tool-inputschema): \{ \$schema?: string; type: "object"; \[key: string]: unknown };\
  [outputSchema](#tool-outputschema)?: \{ \$schema?: string; \[key: string]: unknown };\
  [annotations](#tool-annotations)?: [ToolAnnotations](#toolannotations);\
  [\_meta](#tool-_meta)?: [MetaObject](#metaobject);\
}Definition for a tool the client can call.  <details> <summary>Example: With default 2020-12 input schema[Permalink](#tool-example-with-default-2020-12-input-schema)</summary><pre>`{  "name": "calculate_sum",  "description": "Add two numbers",  "inputSchema": {    "type": "object",    "properties": {      "a": { "type": "number" },      "b": { "type": "number" }    },    "required": ["a", "b"]  }} `Copy</pre> </details> <details> <summary>Example: With explicit draft-07 input schema[Permalink](#tool-example-with-explicit-draft-07-input-schema)</summary><pre>`{  "name": "calculate_sum",  "description": "Add two numbers",  "inputSchema": {    "$schema": "http://json-schema.org/draft-07/schema#",    "type": "object",    "properties": {      "a": { "type": "number" },      "b": { "type": "number" }    },    "required": ["a", "b"]  }} `Copy</pre> </details> <details> <summary>Example: With no parameters[Permalink](#tool-example-with-no-parameters)</summary><pre>`{  "name": "get_current_time",  "description": "Returns the current server time",  "inputSchema": {    "type": "object",    "additionalProperties": false  }} `Copy</pre> </details> <details> <summary>Example: With a composition input schema[Permalink](#tool-example-with-a-composition-input-schema)</summary><pre>`{  "name": "find_resource",  "title": "Resource Finder",  "description": "Find a resource by ID or name",  "inputSchema": {    "type": "object",    "properties": {      "id": {        "type": "string",        "description": "Resource ID"      },      "name": {        "type": "string",        "description": "Resource name"      }    },    "oneOf": [{ "required": ["id"] }, { "required": ["name"] }]  }} `Copy</pre> </details> <details> <summary>Example: With output schema for structured content[Permalink](#tool-example-with-output-schema-for-structured-content)</summary><pre>`{  "name": "get_weather_data",  "title": "Weather Data Retriever",  "description": "Get current weather data for a location",  
"inputSchema": {    "type": "object",    "properties": {      "location": {        "type": "string",        "description": "City name or zip code"      }    },    "required": ["location"]  },  "outputSchema": {    "type": "object",    "properties": {      "temperature": {        "type": "number",        "description": "Temperature in celsius"      },      "conditions": {        "type": "string",        "description": "Weather conditions description"      },      "humidity": {        "type": "number",        "description": "Humidity percentage"      }    },    "required": ["temperature", "conditions", "humidity"]  }} `Copy</pre> </details> <details> <summary>Example: With an array output schema[Permalink](#tool-example-with-an-array-output-schema)</summary><pre>`{  "name": "list_users",  "title": "User List",  "description": "Returns a list of all users",  "inputSchema": {    "type": "object",    "properties": {}  },  "outputSchema": {    "type": "array",    "items": {      "type": "object",      "properties": {        "id": {          "type": "string",          "description": "User ID"        },        "name": {          "type": "string",          "description": "User name"        },        "email": {          "type": "string",          "description": "User email"        }      },      "required": ["id", "name", "email"]    }  }} `Copy</pre> </details> icons?: Icon\[][Permalink](#tool-icons) Optional set of sized icons that the client can display in a user interface. 
Clients that support rendering icons MUST support at least the following MIME types: <ul> <li>`image/png` - PNG images (safe, universal compatibility)</li> <li>`image/jpeg` (and `image/jpg`) - JPEG images (safe, universal compatibility)</li> </ul> Clients that support rendering icons SHOULD also support: <ul> <li>`image/svg+xml` - SVG images (scalable but requires security precautions)</li> <li>`image/webp` - WebP images (modern, efficient format)</li> </ul>  Inherited from Icons.icons name: string[Permalink](#tool-name) Intended for programmatic or logical use, but used as a display name in past specs or fallback (if title isn't present).  Inherited from BaseMetadata.name title?: string[Permalink](#tool-title) Intended for UI and end-user contexts — optimized to be human-readable and easily understood,
even by those unfamiliar with domain-specific terminology. If not provided, the name should be used for display (except for [Tool](#),
where `annotations.title` should be given precedence over using `name`,
if present).  Inherited from BaseMetadata.title description?: string[Permalink](#tool-description) A human-readable description of the tool. This can be used by clients to improve the LLM's understanding of available tools. It can be thought of like a "hint" to the model.  inputSchema: \{ \$schema?: string; type: "object"; \[key: string]: unknown }[Permalink](#tool-inputschema) A JSON Schema object defining the expected parameters for the tool. Tool arguments are always JSON objects, so `type: "object"` is required at the root.
Beyond that, any JSON Schema 2020-12 keyword may appear alongside `type` — including
composition keywords (`oneOf`, `anyOf`, `allOf`, `not`), conditional keywords
(`if`/`then`/`else`), reference keywords (`$ref`, `$defs`, `$anchor`), and any other
standard validation or annotation keywords. When using composition keywords, declare `properties` at the schema root and keep the
branches to presence assertions such as `required`. A subschema that fails on a type
error is indistinguishable from one that does not apply, so type constraints placed
inside `oneOf` branches are not enforced for whichever branch does not match. Property schemas may carry an `x-mcp-header` annotation to mirror the
argument value into an HTTP header on the Streamable HTTP transport. See
the Streamable HTTP transport specification for the validity and
extraction rules. Defaults to JSON Schema 2020-12 when no explicit `$schema` is provided.  outputSchema?: \{ \$schema?: string; \[key: string]: unknown }[Permalink](#tool-outputschema) An optional JSON Schema object defining the structure of the tool's output returned in
the structuredContent field of a [CallToolResult](#calltoolresult). This can be any valid JSON Schema 2020-12. Defaults to JSON Schema 2020-12 when no explicit `$schema` is provided.  annotations?: ToolAnnotations[Permalink](#tool-annotations) Optional additional tool information. Display name precedence order is: `title`, `annotations.title`, then `name`.  \_meta?: MetaObject[Permalink](#tool-_meta)&#x20;
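
The `oneOf` guidance for `inputSchema` can be seen on the `find_resource` arguments. This sketch models a few keywords as plain predicates instead of using a real JSON Schema validator; `hasKey`, `stringIfPresent`, `allOf`, and `oneOf` are hypothetical stand-ins.

```typescript
type Args = Record<string, unknown>;
type Check = (args: Args) => boolean;

// Hypothetical stand-ins for a few JSON Schema keywords.
const hasKey = (key: string): Check => (args) => key in args; // required
const stringIfPresent = (key: string): Check => (args) =>
  !(key in args) || typeof args[key] === "string"; // properties + type
const allOf = (...checks: Check[]): Check => (args) =>
  checks.every((check) => check(args));
const oneOf = (...checks: Check[]): Check => (args) =>
  checks.filter((check) => check(args)).length === 1;

// Discouraged layout: type constraints live inside the branches.
const typesInBranches = oneOf(
  allOf(hasKey("id"), stringIfPresent("id")),
  allOf(hasKey("name"), stringIfPresent("name")),
);

// Recommended layout: types at the root, branches only assert presence.
const typesAtRoot = allOf(
  stringIfPresent("id"),
  stringIfPresent("name"),
  oneOf(hasKey("id"), hasKey("name")),
);

const badArgs: Args = { id: "r-1", name: 42 };
console.log(typesInBranches(badArgs)); // prints true
console.log(typesAtRoot(badArgs)); // prints false
```

In the first layout, the type error on `name` makes the second branch fail, which leaves exactly one matching branch, so the numeric `name` passes validation.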
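
The display name precedence maps onto a short fallback chain. A minimal sketch, where `displayName` is a hypothetical helper and the type is trimmed to the fields it reads:

```typescript
// Trimmed view of Tool.
interface NamedTool {
  name: string;
  title?: string;
  annotations?: { title?: string };
}

// Hypothetical helper: title, then annotations.title, then name.
function displayName(tool: NamedTool): string {
  return tool.title ?? tool.annotations?.title ?? tool.name;
}

console.log(displayName({ name: "list_users", title: "User List" })); // prints User List
console.log(displayName({ name: "calculate_sum" })); // prints calculate_sum
```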

### `ToolAnnotations`

interface ToolAnnotations \{\
  [title](#toolannotations-title)?: string;\
  [readOnlyHint](#toolannotations-readonlyhint)?: boolean;\
  [destructiveHint](#toolannotations-destructivehint)?: boolean;\
  [idempotentHint](#toolannotations-idempotenthint)?: boolean;\
  [openWorldHint](#toolannotations-openworldhint)?: boolean;\
}Additional properties describing a [Tool](#tool) to clients. NOTE: all properties in `ToolAnnotations` are **hints**.
They are not guaranteed to provide a faithful description of
tool behavior (including descriptive properties like `title`). Clients should never make tool use decisions based on `ToolAnnotations`
received from untrusted servers.  title?: string[Permalink](#toolannotations-title) A human-readable title for the tool.  readOnlyHint?: boolean[Permalink](#toolannotations-readonlyhint) If true, the tool does not modify its environment. Default: false  destructiveHint?: boolean[Permalink](#toolannotations-destructivehint) If true, the tool may perform destructive updates to its environment.
If false, the tool performs only additive updates. (This property is meaningful only when `readOnlyHint == false`) Default: true  idempotentHint?: boolean[Permalink](#toolannotations-idempotenthint) If true, calling the tool repeatedly with the same arguments
will have no additional effect on its environment. (This property is meaningful only when `readOnlyHint == false`) Default: false  openWorldHint?: boolean[Permalink](#toolannotations-openworldhint) If true, this tool may interact with an "open world" of external
entities. If false, the tool's domain of interaction is closed.
For example, the world of a web search tool is open, whereas that
of a memory tool is not. Default: true&#x20;
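
A sketch of how a client might apply these defaults while ignoring hints from untrusted servers. `resolveHints`, `needsConfirmation`, the `serverTrusted` flag, and the confirmation policy itself are assumptions for illustration, not behavior the schema prescribes.

```typescript
interface ToolAnnotations {
  title?: string;
  readOnlyHint?: boolean;
  destructiveHint?: boolean;
  idempotentHint?: boolean;
  openWorldHint?: boolean;
}

// Hypothetical helper: fills in the documented default for each missing hint.
function resolveHints(annotations: ToolAnnotations = {}) {
  return {
    readOnlyHint: annotations.readOnlyHint ?? false,
    destructiveHint: annotations.destructiveHint ?? true,
    idempotentHint: annotations.idempotentHint ?? false,
    openWorldHint: annotations.openWorldHint ?? true,
  };
}

// Hypothetical policy: decide whether to ask the user before calling a tool.
function needsConfirmation(
  annotations: ToolAnnotations | undefined,
  serverTrusted: boolean,
): boolean {
  // Hints from untrusted servers are not consulted at all.
  if (!serverTrusted) {
    return true;
  }
  const hints = resolveHints(annotations);
  // destructiveHint is meaningful only when readOnlyHint is false.
  if (hints.readOnlyHint) {
    return false;
  }
  return hints.destructiveHint;
}
```

Because the defaults describe a tool as not read-only and potentially destructive, a tool with no annotations requires confirmation under this policy even on a trusted server.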